# Manage plugins for your organization
Source: https://claude.com/docs/plugins/admin

Control which plugins members of your Team or Enterprise organization can use in claude.ai and Cowork: see what you have, add your own, and set availability.

Owners of a [Team or Enterprise](https://claude.com/pricing) organization decide which plugins members can use in claude.ai and Cowork from [**Organization settings > Plugins & skills**](https://claude.ai/admin-settings/skills). You set each plugin's availability: hidden, available for members to install, installed for everyone, or required. You can also add your organization's own plugins from a GitHub or GitLab repository or a zip file.

This page is for Owners, and for Enterprise members whose role includes managing the organization's plugins.

> [!NOTE]
>
> * If you set plugin policy for the Claude Code command line, see [managed settings](https://code.claude.com/docs/en/plugins/org) in the Claude Code docs
> * If you want one plugin to reach members in claude.ai and Cowork and developers in the Claude Code command line, and need to decide between this page and managed settings, or use the two together, see [Roll out a plugin to your whole organization](/docs/plugins/org-rollout)
> * If you run Claude Desktop on your own model provider, see [MCP, plugins, skills, and hooks](/docs/third-party/claude-desktop/extensions)

To start, go to [**Plugins & skills** or **Plugins**](https://claude.ai/admin-settings/skills?tab=inventory) in **Organization settings**. From there you can [review what your organization has](#review-your-organization%E2%80%99s-inventory), [set each plugin's availability](#set-availability), or [add your organization's own plugins](#add-your-own-plugins).

## Find your organization's plugin settings

On Team and Enterprise plans, Owners and Primary Owners manage your organization's plugins in **Organization settings**. On Enterprise, members whose custom role includes viewing or managing the organization's libraries can open these settings too. That permission is the **Libraries** row in the roles editor at **Organization settings > Roles**.

**Organization settings** has one of three layouts. To tell which one you have, check what it lists:

* **A Plugins & skills page**: tabs such as **Inventory**, **Marketplaces**, **Requests**, and **Policy**
* **A Library group**: separate pages such as **Plugins**, **Marketplaces**, **Requests**, and **Policy**. The **Plugins** page lists what the **Inventory** tab lists on the **Plugins & skills** page
* **A Skills page beside Plugins and Marketplaces pages**: an earlier layout, whose pages and controls can differ from the ones in the other two layouts

If you have the **Plugins & skills** page or the **Library** group, the settings links in this guide open the matching tab or page.

The role labeled **Admin** in your members list doesn't include access to these settings. If your role can only view libraries, you see the settings pages but not the **Add** menu, the **Add plugins** button, or the availability settings.

### Inventory

The [**Inventory**](https://claude.ai/admin-settings/skills?tab=inventory) tab, or the **Plugins** page, lists your organization's plugins and skills and who can use each one. This is where you [review what you have](#review-your-organization%E2%80%99s-inventory), [set availability](#set-availability), and [add your own plugins](#add-your-own-plugins).

### Marketplaces

The [**Marketplaces**](https://claude.ai/admin-settings/skills?tab=marketplaces) tab or page lists the repositories and catalogs your organization's plugins come from, with the sync status of each one. This is where you [re-sync a marketplace, turn on automatic sync, or remove a source](#manage-synced-marketplaces).

### Organization skills

The **Organization skills** tab holds skills your organization uploaded that haven't moved into the **Inventory** tab yet. The tab appears only while your organization has such skills.

### Requests

The [**Requests**](https://claude.ai/admin-settings/skills?tab=requests) tab or page lists plugins and skills that members have asked to publish to your organization. This is where you [approve or deny them](#review-plugins-that-members-publish).

### Policy

The [**Policy**](https://claude.ai/admin-settings/skills?tab=policy) tab or page holds the switches for what members can do themselves: [create and add their own](#control-what-members-add-themselves), [share with each other](#let-members-share-plugins-with-each-other), and [publish to the organization](#review-plugins-that-members-publish). It also holds two other switches. **Skill and plugin security scanning** turns on the [security scan](/docs/plugins/scanning) whose result the **Inventory** tab shows, and a separate switch [turns plugins and skills off for everyone](#turn-plugins-and-skills-off-for-everyone).

## Review your organization's inventory

The [**Inventory**](https://claude.ai/admin-settings/skills?tab=inventory) tab, or the **Plugins** page, lists the skills and plugins your organization governs in one table. The table includes what your organization uploaded or syncs from a marketplace, plugins from Anthropic's catalogs (Anthropic's default marketplaces), and what members created for themselves or shared.

Each row has these columns. Read across a row to see where an item came from and who has it:

* **Name**: the item's name, and for an item a member created, who created it
* **Source**: the marketplace or repository the item comes from, or **Member** for an item a member created
* **Security scan**: the result of the item's security scan. You see this column when [security scanning](#policy) is on. Otherwise, a **Version** column appears in its place
* **Capabilities**: the connectors and tools the item uses
* **Audience**: who can use the item, such as everyone or specific groups
* **Users (30d)**: how many people in your organization used the item in the last 30 days

Use the controls above the table to narrow it to the items you're looking for:

* **Search by name**: find an item by its name
* **Source**: show items from your organization's marketplaces, from Anthropic, or from members
* **Audience**: show items by who can use them
* **Add filter**: filter by **Author** to show one person's items. On the **Inventory** tab, you can also filter by **Type** to show only skills or only plugins
* **Sort**: order the table by **Newest**, **Name A–Z**, or **Most users**

### Open an item's page

Select a row to open the item's page. For an item your organization uploaded or syncs, the page shows:

* The item's availability and any group settings, which [Set availability](#set-availability) and [Limit to user groups on Enterprise](#limit-to-user-groups-on-enterprise) describe
* What the item connects to
* The item's versions, each with its date, who added it, and how it arrived, such as a GitHub push or an upload. To see what changed, open a version's menu and select **Compare with current**. To go straight to the versions from the table, open the menu at the end of the item's row and select **Version history**

The item's page shows this information in one of two forms:

* **Opened from the Inventory tab**: the item's page has sections such as **Connectors & tools** and **Version history**
* **Opened from the Plugins page**: the item's page shows the same information on tabs

When the item's security scan warns, fails, or couldn't run, a notice on the page gives the result and the reason. To run the scan again, open the menu on the item's page and select **Retry scan**.

To add a version of an item your organization uploaded, open the item's menu and select **Upload new version**. To remove an item your organization uploaded, use the delete option in the same menu.

For an item a member created for themselves, the page shows who created it, who they've shared it with, and any request to publish it.

### Roll back to an earlier version

For an item your organization uploads, you can make any earlier version the one members get:

**1. Open the item's version history**

Go to the [**Inventory**](https://claude.ai/admin-settings/skills?tab=inventory) tab of **Plugins & skills**, or to the **Plugins** page, in **Organization settings**. Open the menu at the end of the item's row and select **Version history**. The version members get now is marked **Current**.

**2. Compare the earlier version**

To see how an earlier version differs from the current one, open that version's menu and select **Compare with current**.

**3. Revert to the version**

Open the menu of the version you want, select **Revert to this version**, and confirm.

Members then get that version, and **Current** moves to it. Reverting deletes nothing, so every version stays in the list. To go forward again, open a newer version's menu and select **Make this the current version**.
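
One way to picture this behavior is a list of versions that only grows, plus a pointer that marks **Current**. The minimal sketch below models it that way. The `VersionHistory` class, its methods, and the version labels are hypothetical.

```python
from dataclasses import dataclass


@dataclass
class VersionHistory:
    """Hypothetical model of an uploaded item's versions."""

    versions: list[str]
    current: int  # index of the version marked Current

    def make_current(self, label: str) -> None:
        # Reverting and going forward both move the pointer; nothing is deleted.
        self.current = self.versions.index(label)

    def members_get(self) -> str:
        return self.versions[self.current]


history = VersionHistory(versions=["v1", "v2", "v3"], current=2)  # hypothetical version labels
history.make_current("v1")
print(history.members_get(), history.versions)  # v1 ['v1', 'v2', 'v3']
```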

Reverting isn't available for an item synced from a repository. Fix the plugin in the repository and push to the default branch. Then open the marketplace from [**Marketplaces**](https://claude.ai/admin-settings/skills?tab=marketplaces) in **Organization settings** and select **Re-sync**, or **Check for updates** if the button shows that instead. [Update through organization settings](/docs/plugins/org-rollout#update-through-organization-settings) has the steps.

While the repository is being fixed, you can [set the plugin's availability](#set-availability) to **Not available**. Members stop seeing the plugin and Claude stops loading it for them, including members who had it installed. Two cases need an extra change:

* **Nested folders**: if the plugin's folder is inside another plugin's folder, set the outer plugin to **Not available** too
* **Group settings on Enterprise**: a group's own **Group access…** setting replaces the organization-wide one for that group's members, as [Limit to user groups on Enterprise](#limit-to-user-groups-on-enterprise) explains. Set any group that has one for this plugin to **Not available** as well

Set the availability back when the fix has synced. Don't use **Delete source** on the marketplace for this, because it permanently deletes every plugin in that marketplace for every member.
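
Hiding one plugin can mean changing several settings. This sketch lists them, given each plugin's folder and any group settings that you copy in by hand. The function, plugin names, folders, and group name are hypothetical, and it assumes that group settings on an outer plugin need the same change.

```python
from pathlib import PurePosixPath


def settings_to_hide(
    target: str,
    folders: dict[str, str],
    group_access: dict[str, dict[str, str]],
) -> list[tuple[str, str]]:
    """Hypothetical helper: list (plugin, scope) pairs to set to Not available."""
    inner = PurePosixPath(folders[target])
    # An outer plugin is one whose folder contains the target's folder.
    outer = [
        name
        for name, folder in folders.items()
        if PurePosixPath(folder) in inner.parents
    ]
    steps = []
    for name in [target, *outer]:
        steps.append((name, "organization"))
        # Assumption: group settings matter for outer plugins as well.
        for group, value in group_access.get(name, {}).items():
            if value != "Not available":
                steps.append((name, group))
    return steps


# Hypothetical plugins, folders, and group setting.
folders = {"legal": "./plugins/legal", "contracts": "./plugins/legal/contracts"}
group_access = {"contracts": {"Legal team": "Required"}}
for plugin, scope in settings_to_hide("contracts", folders, group_access):
    print(f"Set {plugin} to Not available for: {scope}")
```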

### Remove a file or sensitive information from all versions

Uploading a fix or reverting doesn't remove a file, because every version is kept. To remove the file from all versions, delete the plugin and add it again. If the plugin's folder is or was inside another plugin's folder, do the same for the outer plugin afterward, because its versions include the inner plugin's files.

> [!WARNING]
>
> If the file contained a password or key, change that password or key first, because people may already have a copy.

To replace a plugin your organization uploaded, follow these steps:

**1. Delete the plugin**

Go to the [**Inventory**](https://claude.ai/admin-settings/skills?tab=inventory) tab of **Plugins & skills**, or to the **Plugins** page, in **Organization settings**. Delete the plugin from the menu at the end of its row.

**2. Upload the fixed plugin**

Upload the fixed plugin, as [Add your own plugins](#add-your-own-plugins) describes.

**3. Set its availability again**

[Set the plugin's availability](#set-availability) again, including any [group settings](#limit-to-user-groups-on-enterprise). Until you do, it uses the marketplace's **Default access**.

For a plugin synced from a repository, the steps depend on whether its marketplace has other plugins. If the plugin is the only one in its marketplace, removing its entry from `marketplace.json` deletes nothing. Instead, open the marketplace's menu in [**Marketplaces**](https://claude.ai/admin-settings/skills?tab=marketplaces) and use the delete option, such as **Delete source**. Then [connect the fixed repository](/docs/plugins/org-sync) and set availability again.

To replace any other plugin synced from a repository, follow these steps:

**1. Remove the plugin's entry**

Remove the plugin's entry from `marketplace.json`, then [sync the marketplace](#manage-synced-marketplaces).

**2. Check that the plugin is gone**

Check that the plugin is gone from the [**Inventory**](https://claude.ai/admin-settings/skills?tab=inventory) tab or the **Plugins** page.

**3. Add the fixed plugin back**

Add the fixed plugin back to `marketplace.json` and sync again. Then check its [availability](#set-availability) and any [group settings](#limit-to-user-groups-on-enterprise).
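
The `marketplace.json` edits in steps 1 and 3 can be sketched as two small helpers. The function names are hypothetical, and the sketch assumes the file has a top-level `plugins` list whose entries each have a `name`.

```python
import json
from pathlib import Path


def _save(path: Path, data: dict) -> None:
    path.write_text(json.dumps(data, indent=2) + "\n", encoding="utf-8")


def remove_plugin_entry(path: Path, name: str) -> dict:
    """Hypothetical helper for step 1. Returns the entry it removed."""
    data = json.loads(path.read_text(encoding="utf-8"))
    # Assumption: entries live in a top-level "plugins" list, keyed by "name".
    matches = [entry for entry in data["plugins"] if entry["name"] == name]
    if not matches:
        raise KeyError(name)
    kept = [entry for entry in data["plugins"] if entry["name"] != name]
    if not kept:
        # Removing the only entry deletes nothing, so stop here.
        raise ValueError("only plugin in this marketplace: delete the source instead")
    data["plugins"] = kept
    _save(path, data)
    return matches[0]


def add_plugin_entry(path: Path, entry: dict) -> None:
    """Hypothetical helper for step 3."""
    data = json.loads(path.read_text(encoding="utf-8"))
    data["plugins"].append(entry)
    _save(path, data)
```

Each helper edits only the local file. Push to the default branch and sync after each edit, and complete step 2 in between.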

If you can't delete the plugin yet, [set it to **Not available**](#set-availability) for everyone, including [groups with their own setting](#limit-to-user-groups-on-enterprise). This hides it from members but doesn't delete anything. If its folder is or was inside another plugin's folder, do the same for the outer plugin. A plugin that an admin [added in Claude Tag](/docs/claude-tag/admins/add-connections#attach-plugins) can still load when Claude works in a Slack channel.

## Control which plugins members get

From **Organization settings**, you can set a plugin's availability, add your own plugins, and manage synced marketplaces. You can also decide what members can add, share, and publish, and set availability for user groups.

### Set availability

A plugin's availability decides whether it's hidden from members, available for them to install, installed for them automatically, or always on. In the plugin's row menu, this setting is labeled **Default access**. To set it:

**1. Open Inventory or Plugins**

Go to the [**Inventory**](https://claude.ai/admin-settings/skills?tab=inventory) tab of **Plugins & skills**, or to the **Plugins** page, in **Organization settings**.

**2. Open the plugin's menu**

Open the menu at the end of the plugin's row.

**3. Select Default access**

Select **Default access**.

**4. Choose a value**

Choose **Not available**, **Available to install**, **Installed by default**, or **Required**. If the menu shows **Available** and **Added by default**, those are **Available to install** and **Installed by default**.

The availability setting also appears under other labels: **Audience** in the table and **Group access…** for a user group.

Each availability value decides what members see and whether they can remove the plugin:

| Setting | What members see | Can members remove it? |
| :- | :- | :- |
| **Not available** | Nothing; the plugin is hidden and can't be installed, though a plugin that an admin [added in Claude Tag](/docs/claude-tag/admins/add-connections#attach-plugins) can still load when Claude works in a Slack channel | Not applicable |
| **Available to install** | The plugin is listed for members to find, and they install it if they want it | Yes |
| **Installed by default** | The plugin is already installed for every member | Members can turn it off |
| **Required** | The plugin is installed and always on | No; members can't turn it off or remove it |
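
If you keep your own records of plugin policy, the table can be written as a lookup that also accepts the alternate menu labels. This is a sketch: `MemberView`, its fields, and `member_view` are hypothetical, and it leaves out the Claude Tag exception.

```python
from typing import NamedTuple, Optional


class MemberView(NamedTuple):
    """Hypothetical summary of one table row."""

    visible: bool
    preinstalled: bool
    can_opt_out: Optional[bool]  # remove or turn off; None means not applicable


AVAILABILITY = {
    "Not available": MemberView(False, False, None),
    "Available to install": MemberView(True, False, True),
    "Installed by default": MemberView(True, True, True),
    "Required": MemberView(True, True, False),
}

# Some menus show these labels for the same two values.
ALIASES = {
    "Available": "Available to install",
    "Added by default": "Installed by default",
}


def member_view(label: str) -> MemberView:
    return AVAILABILITY[ALIASES.get(label, label)]


print(member_view("Added by default").preinstalled)  # True
```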

> [!NOTE]
>
> These settings apply to the whole plugin, not to one version. When you change a plugin from **Not available** to another setting, or give more groups access, the members who gain access can also open its earlier versions, including versions added while it was hidden. To take something out of every version, see [Remove a file or sensitive information from all versions](#remove-a-file-or-sensitive-information-from-all-versions).

Availability doesn't add a plugin's bundled connectors. If a plugin you install by default or require includes a connector, an Owner also adds that connector in [**Organization settings > Connectors**](https://claude.ai/admin-settings/connectors), and members then connect it with their own account.

> [!WARNING]
>
> If you want to hide a plugin, don't put it inside another plugin's folder. Members who can see the outer plugin can read the inner plugin's files, even when the inner plugin is **Not available**. Claude can also load the inner plugin's skills with the outer plugin, such as when a `skills` path in the outer plugin's `plugin.json` covers them.
>
> If one plugin's `source` in `marketplace.json` is `./`, every other plugin in that repository is inside its folder. Give each plugin a separate folder instead, such as `./plugins/legal` and `./plugins/finance`. The outer plugin's earlier versions keep the files after you move them. To take them out of every version, see [Remove a file or sensitive information from all versions](#remove-a-file-or-sensitive-information-from-all-versions).

You can set availability for plugins your organization owns and for plugins from Anthropic's catalogs. An item a member created for themselves has no availability setting.

A **Required** plugin also stays on in Claude Code sessions that sync the member's account plugins. [Choose a rollout route](/docs/plugins/org-rollout#choose-a-rollout-route) says which sessions sync, and [Control which synced plugins load](https://code.claude.com/docs/en/plugins/loading#control-which-synced-plugins-load) in the Claude Code docs covers what the member sees there.
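
You can check a repository for the nested folders in the warning above before you sync it. This minimal sketch assumes `marketplace.json` has a top-level `plugins` list with `name` and `source` fields, and it looks only at sources that are relative path strings. The function and plugin names are hypothetical.

```python
import json
from pathlib import PurePosixPath


def nested_plugins(marketplace: dict) -> list[tuple[str, str]]:
    """Hypothetical check: return (outer, inner) pairs of nested plugin folders."""
    # Assumption: folder sources are strings; other source types are skipped.
    folders = {
        entry["name"]: PurePosixPath(entry["source"])
        for entry in marketplace["plugins"]
        if isinstance(entry["source"], str)
    }
    return [
        (outer, inner)
        for outer, outer_path in folders.items()
        for inner, inner_path in folders.items()
        if outer_path in inner_path.parents
    ]


# "./" is the repository root, so it contains every other plugin's folder.
nested = json.loads("""{"plugins": [
    {"name": "everything", "source": "./"},
    {"name": "legal", "source": "./plugins/legal"}
]}""")
separate = json.loads("""{"plugins": [
    {"name": "legal", "source": "./plugins/legal"},
    {"name": "finance", "source": "./plugins/finance"}
]}""")
print(nested_plugins(nested))    # [('everything', 'legal')]
print(nested_plugins(separate))  # []
```

An empty result describes only the current layout. Earlier versions of an outer plugin still hold the files it contained.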

### Add your own plugins

Adding a plugin or skill of your own puts it on the **Inventory** tab or the **Plugins** page, private to your organization, where you then [set its availability](#set-availability) for members. To add one:

**1. Open Plugins & skills or Plugins**

Go to [**Plugins & skills** or **Plugins**](https://claude.ai/admin-settings/skills?tab=inventory) in **Organization settings**.

**2. Choose the source**

On the **Plugins & skills** page, select **Add**, then choose where the plugin or skill comes from:

* **Upload a skill** or **Create a skill**: one skill for your organization
* **Upload a plugin**: a plugin zip
* **Create a plugin**: a plugin you write in the browser
* **Sync from GitHub** or **Sync from GitLab**: a [plugin marketplace](https://code.claude.com/docs/en/plugins/create-marketplace) repository that contains your plugins
* **Add marketplace**: another source of plugins, such as one of Anthropic's catalogs

On the **Plugins** page, select **Add plugins**, then choose where the plugin or skill comes from:

* **Upload a file**: a plugin zip or a skill file
* **Create a plugin**: a plugin you write in the browser
* **Sync from GitHub** or **Sync from GitLab**: a [plugin marketplace](https://code.claude.com/docs/en/plugins/create-marketplace) repository that contains your plugins
* **Browse Anthropic sources**: one of Anthropic's catalogs

Where **Organization settings** has the **Plugins** page, add another marketplace with **Add marketplace** on the **Marketplaces** page.

A marketplace you add appears in [**Marketplaces**](https://claude.ai/admin-settings/skills?tab=marketplaces), and its plugins appear on the **Inventory** tab or the **Plugins** page. Adding plugins here doesn't publish them anywhere.

[Sync your organization's plugins from a repository](/docs/plugins/org-sync) covers the repository requirements for syncing, the GitLab setup, and how members receive the plugins without needing access to the repository themselves.
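
Because every uploaded version is kept, it helps to review what goes into a plugin zip before you upload it. This sketch zips a plugin folder and returns the file list. The function and the skip list are hypothetical.

```python
import zipfile
from pathlib import Path

# Hypothetical skip list: extend it with anything that shouldn't reach members.
SKIP_NAMES = {".git", ".env", ".DS_Store", "__pycache__"}


def build_plugin_zip(folder: Path, out: Path) -> list[str]:
    """Zip `folder` into `out` (a path outside `folder`) and list what was added."""
    added = []
    with zipfile.ZipFile(out, "w", zipfile.ZIP_DEFLATED) as archive:
        for path in sorted(folder.rglob("*")):
            relative = path.relative_to(folder)
            # Skip a file if its name or any parent folder is on the skip list.
            if path.is_file() and not SKIP_NAMES.intersection(relative.parts):
                archive.write(path, relative.as_posix())
                added.append(relative.as_posix())
    return added
```

A skip list matches names only, so read the returned list for passwords or keys stored under other names.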

### Manage synced marketplaces

The [**Marketplaces**](https://claude.ai/admin-settings/skills?tab=marketplaces) tab or page in **Organization settings** lists each marketplace your organization's plugins come from, with its sync status and its number of items. Select a marketplace to open its page, where these controls decide when it syncs and what availability its plugins start with:

* **Re-sync**: sync the marketplace now. If the button shows **Check for updates** instead, select that. The same action is in the marketplace's row menu on the **Marketplaces** tab or page. A marketplace syncs only when you select this action or, with **Sync automatically** on, when someone pushes to the repository's default branch. Nothing syncs on a schedule
* **Sync automatically**: start a sync when someone pushes to the repository's default branch. This control is in the **Sync** section, and it requires a webhook on the repository
* **Default access**: the availability for every plugin from this marketplace that doesn't have its own setting, including plugins added to it later. For Anthropic's directory, the choices are **Not available** and **Available to install** only

If a sync fails, the marketplace's page shows the date and the reason, with a **View affected items** link when the sync skipped any plugins.
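
If a change hasn't reached members, it can help to check whether it should have started a sync at all. This sketch restates the **Re-sync** and **Sync automatically** rules as a function. The function, the event names, and the `main` default branch are assumptions for illustration.

```python
def starts_sync(
    event: str,
    auto_sync: bool,
    has_webhook: bool,
    branch: str = "",
    default_branch: str = "main",  # assumption: the default branch is "main"
) -> bool:
    """Hypothetical model of what starts a marketplace sync."""
    if event == "re-sync":
        # Selecting Re-sync or Check for updates starts a sync.
        return True
    if event == "push":
        # A push counts only with Sync automatically on, a webhook in place,
        # and the default branch as the target.
        return auto_sync and has_webhook and branch == default_branch
    # Nothing else starts a sync; there is no schedule.
    return False


print(starts_sync("push", True, True, branch="feature"))  # False
```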

#### Remove one of Anthropic's sources

You can remove a catalog source, such as Anthropic's directory or a partner catalog, so that members no longer see plugins from it:

**1. Open Marketplaces**

Go to [**Marketplaces**](https://claude.ai/admin-settings/skills?tab=marketplaces) in **Organization settings**.

**2. Find the catalog's row**

Find the row that shows **Catalog** under its name. Its **Sync** column reads **Managed by Anthropic**, or **Managed by** the partner's name for a partner catalog.

**3. Remove it from the organization**

Open the menu at the end of the row and select **Remove from organization**.

**4. Confirm**

In **Remove source**, select **Remove**.

To add the source back, go to [**Marketplaces**](https://claude.ai/admin-settings/skills?tab=marketplaces) in **Organization settings**, then:

* **On the Marketplaces tab of Plugins & skills**: select **Add**, then **Add marketplace**, then **Browse Anthropic sources**, and select **Add** next to the source
* **On the Marketplaces page**: select **Add marketplace**, then **Browse Anthropic sources**, and select **Add** next to the source

### Control what members add themselves

Members can add plugins of their own from **Add** on [their plugins](https://claude.ai/customize/plugins/yours): a marketplace by URL, an uploaded file, **Create a plugin**, or **Create with Claude**. The setting that lets members create skills also controls those options.

Go to [**Organization settings > Plugins & skills > Policy**](https://claude.ai/admin-settings/skills?tab=policy) and turn **User-created skills** on or off. When **User-created skills** is off, members can't upload or create skills, and the plugin options don't appear in their **Add** menu. If your organization settings list **Policy** as its own page instead, open **Policy** and turn **Members can create plugins** on or off.

> [!NOTE]
>
> On Enterprise, a member with [custom roles](https://support.claude.com/en/articles/13930452-manage-custom-roles-on-enterprise-plans) also needs the **Create skills** capability in at least one of those roles. To set it, go to [**Organization settings > Roles**](https://claude.ai/admin-settings/roles) and open a role's **Capabilities** tab. A role can't grant a capability that's off for the organization.

For the Claude Code command line, the counterpart is managed settings. [Restrict what users can install](https://code.claude.com/docs/en/plugins/org#restrict-what-users-can-install) in the Claude Code docs covers those keys.
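
For claude.ai, the **Policy** switch and the Enterprise role capability combine roughly as in this sketch. The function and the way roles are represented (a set of capability names per role) are hypothetical.

```python
def can_add_own_plugins(org_switch_on: bool, custom_roles: list[set[str]]) -> bool:
    """Hypothetical check. Each role is a set of capability names."""
    if not org_switch_on:
        # A role can't grant a capability that's off for the organization.
        return False
    if not custom_roles:
        # Assumption: without custom roles, only the organization switch applies.
        return True
    # One role with the capability is enough.
    return any("Create skills" in role for role in custom_roles)


print(can_add_own_plugins(False, [{"Create skills"}]))        # False
print(can_add_own_plugins(True, [set(), {"Create skills"}]))  # True
```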

### Restrict which marketplaces can be added

You can use an allowlist, a blocklist, or both to limit which Git repositories your organization's plugin marketplaces come from. No list is set by default. After you set one, Claude checks each Git repository that someone adds as a marketplace in claude.ai and refuses any repository the lists don't permit. Anthropic-built marketplaces are exempt. A repository on both lists is refused.

> [!NOTE]
>
> In claude.ai, some things aren't checked against the lists, such as these:
>
> * **Anthropic-built marketplaces**: the ones listed under **Browse Anthropic sources**. To take one out of your organization, see [Remove one of Anthropic's sources](#remove-one-of-anthropic%E2%80%99s-sources)
> * **Marketplaces you already have**: a marketplace added before you set or changed the lists stays in place
> * **Uploaded plugins**: to stop members uploading plugins, turn off [**User-created skills** or **Members can create plugins**](#control-what-members-add-themselves), which also removes the other plugin options from their **Add** menu

To set the lists, go to [**Organization settings > Claude Code**](https://claude.ai/admin-settings/claude-code) as an Owner and add `strictKnownMarketplaces` (the allowlist), `blockedMarketplaces` (the blocklist), or both under **Managed settings**. For a GitHub repository, add an entry such as `{ "source": "github", "repo": "your-org/approved-plugins" }`.

If your Enterprise organization uses [group configurations](https://code.claude.com/docs/en/server-managed-settings#give-groups-different-settings), put the lists in every group configuration and in the catch-all.
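
The sketch below prints JSON with both lists for each configuration, so that none is missed. It assumes each key takes an array of entries in the GitHub form shown above. The blocked repository, the configuration names, and the helper are hypothetical.

```python
import json

# Assumption: each key holds an array of marketplace entries.
MARKETPLACE_LISTS = {
    "strictKnownMarketplaces": [
        {"source": "github", "repo": "your-org/approved-plugins"},
    ],
    "blockedMarketplaces": [
        {"source": "github", "repo": "example-org/unreviewed-plugins"},  # hypothetical
    ],
}


def with_lists(configs: dict[str, dict]) -> dict[str, dict]:
    """Hypothetical helper: copy each configuration and set both lists on it.

    Other keys are kept; existing values for the two list keys are replaced.
    """
    return {name: {**settings, **MARKETPLACE_LISTS} for name, settings in configs.items()}


# Hypothetical configuration names: one group and the catch-all.
configs = {"engineering": {}, "catch-all": {}}
for name, settings in with_lists(configs).items():
    print(name)
    print(json.dumps(settings, indent=2))
```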

> [!WARNING]
>
> Claude Code applies the same lists to its own marketplaces, including Anthropic's official one. A plugin that a member installed there from a marketplace the lists don't permit stops loading. To keep the official marketplace, see [Allow the official marketplace and your own](https://code.claude.com/docs/en/plugins/org#allow-the-official-marketplace-and-your-own) in the Claude Code docs.

If you set these keys in a settings file on a computer instead, they apply only to Claude Code on that computer, not to claude.ai. To use these keys for the command line, see [Restrict what users can install](https://code.claude.com/docs/en/plugins/org#restrict-what-users-can-install) in the Claude Code docs.

When Claude refuses a marketplace, the person adding it sees one of these messages:

* **A member who adds one from [their plugins](https://claude.ai/customize/plugins/yours)**: **This marketplace isn't on your organization's approved list. Contact your administrator to get it approved.** or **Your organization has blocked this marketplace. Contact your administrator.**
* **You or another manager, when you use Sync from GitHub or Sync from GitLab in Organization settings**: a message that names the repository and the list that refused it
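
The check that runs when a member adds a marketplace can be sketched as follows. The function is hypothetical. It takes whether the repository matches each list as input, and a repository on both lists is blocked.

```python
from typing import Optional

NOT_APPROVED = (
    "This marketplace isn't on your organization's approved list. "
    "Contact your administrator to get it approved."
)
BLOCKED = "Your organization has blocked this marketplace. Contact your administrator."


def refusal(
    on_allowlist: Optional[bool],  # None means the list isn't set
    on_blocklist: Optional[bool],
    anthropic_built: bool = False,
) -> Optional[str]:
    """Hypothetical model: return the member's message, or None if allowed."""
    if anthropic_built:
        return None  # not checked against the lists in claude.ai
    # The blocklist is checked first, so a repository on both lists is blocked.
    if on_blocklist:
        return BLOCKED
    if on_allowlist is False:
        return NOT_APPROVED
    return None


print(refusal(on_allowlist=True, on_blocklist=None))  # None
```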

### Turn plugins and skills off for everyone

You can turn plugins and skills off for your whole organization. Turning them off changes what members get:

* **claude.ai**: members can't add or use plugins, and your organization's own skills are off as well. On **Customize > Plugins**, or **Plugins** if the sidebar shows that instead, members see a notice that Skills is turned off, such as **Skills must be enabled in order to use plugins.**
* **Cowork**: tasks on members' computers start without plugins, including plugins members added to Cowork themselves, and without the skills that sync from claude.ai
* **Code tab**: sessions in Claude Desktop start without the plugins and skills that sync from your organization and members' accounts. Plugins a member installed with Claude Code on their own computer still load
* **Claude Code**: the command line stops loading the plugins it syncs from members' claude.ai accounts
* **Claude Science desktop app**: the app stops getting your organization's plugins and the skills from claude.ai, as [Organization skills](/docs/claude-science/admin-controls#organization-skills) in the Claude Science docs describes
* **Hooks**: when a plugin stops loading, its [hooks](https://code.claude.com/docs/en/hooks) stop running too, even for a plugin you set to **Required**

To stop only the sync into Claude Code, set `syncClaudeAiPlugins` to `false` in Claude Code managed settings instead. That stops the sync into the Claude Code command line and the **Code** tab of Claude Desktop, and leaves plugins on in claude.ai and Cowork. [Control which synced plugins load](https://code.claude.com/docs/en/plugins/loading#control-which-synced-plugins-load) in the Claude Code docs covers that setting.
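
As a minimal sketch, this adds the key to existing managed settings JSON without dropping other keys. The helper is hypothetical, and it assumes `syncClaudeAiPlugins` is a top-level key.

```python
import json


def stop_plugin_sync(settings_json: str) -> str:
    """Hypothetical helper: return the settings with the sync turned off."""
    settings = json.loads(settings_json)
    # Assumption: the key sits at the top level. False serializes as JSON false.
    settings["syncClaudeAiPlugins"] = False
    return json.dumps(settings)


print(stop_plugin_sync("{}"))  # {"syncClaudeAiPlugins": false}
```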

> [!WARNING]
>
> When you turn plugins and skills off, Claude Desktop may remove the synced plugins and skills it saved on members' computers, along with any changes members made to them. Removal can include plugins your organization installs by default or requires, and plugins members installed or uploaded to their own accounts. When you turn plugins and skills back on, those plugins and skills download again, but the changes don't come back.

To turn plugins and skills off:

**1. Open Policy**

Go to [**Policy** in **Organization settings**](https://claude.ai/admin-settings/skills?tab=policy). If **Organization settings** lists **Plugins & skills** or **Skills**, **Policy** is a tab on that page. Otherwise, **Policy** is a page under **Library**.

**2. Turn off plugins and skills**

Turn off the switch for plugins and skills.

To turn plugins and skills back on, turn on the same switch in [**Policy** in **Organization settings**](https://claude.ai/admin-settings/skills?tab=policy).

### Let members share plugins with each other

Members can share a plugin they made with specific people without involving you. These switches in [**Organization settings > Plugins & skills > Policy**](https://claude.ai/admin-settings/skills?tab=policy) control sharing:

* **Skill sharing**: whether members can share skills and plugins they made with specific people in your organization
* **Share with groups**: on Enterprise, whether members can share with user groups as well. It needs **Skill sharing** on too

If your organization settings list **Policy** as its own page instead, open **Policy**, where these switches are named **Members can share plugins with each other** and, on Enterprise, **Members can share plugins with groups**. [Share a plugin with specific people](/docs/plugins/share#share-a-plugin-with-specific-people) covers what members and recipients see.

On Enterprise, a member with [custom roles](https://support.claude.com/en/articles/13930452-manage-custom-roles-on-enterprise-plans) also needs these capabilities, which you set on each role's **Capabilities** tab in [**Organization settings > Roles**](https://claude.ai/admin-settings/roles):

* **To share with people**: **Share skills and plugins with org members**
* **To share with groups**: both **Share skills and plugins with org members** and **Share skills and plugins with groups**
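
The switches and role capabilities for sharing can be sketched together. The function and its parameters are hypothetical, and it assumes a member's capabilities add up across their custom roles.

```python
SHARE_PEOPLE = "Share skills and plugins with org members"
SHARE_GROUPS = "Share skills and plugins with groups"


def can_share(
    with_group: bool,
    skill_sharing: bool,
    share_with_groups: bool,
    custom_roles: list[set[str]],
) -> bool:
    """Hypothetical check. Each role is a set of capability names."""
    if not skill_sharing:
        return False  # both kinds of sharing need Skill sharing on
    if with_group and not share_with_groups:
        return False
    if not custom_roles:
        return True  # assumption: only the switches apply without custom roles
    # Assumption: capabilities combine across all of a member's roles.
    granted = set().union(*custom_roles)
    needed = {SHARE_PEOPLE, SHARE_GROUPS} if with_group else {SHARE_PEOPLE}
    return needed <= granted


print(can_share(True, True, True, [{SHARE_GROUPS}]))  # False
```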

### Stop sharing by a member who left

When someone leaves your organization, the items they shared keep working for the people they shared them with. The **Inventory** tab or the **Plugins** page shows a notice with the number of former members who still share items. To end that sharing:

**1. Open the review**

Go to the [**Inventory**](https://claude.ai/admin-settings/skills?tab=inventory) tab of **Plugins & skills**, or to the **Plugins** page, in **Organization settings**. Select **Review** in the notice.

**2. Stop sharing**

Select a person in the list of former members, then select **Stop sharing** for an item, or stop sharing all of that person's items at once.

**3. Confirm**

Confirm. Everyone the item is shared with loses access right away.

You can also open a former member's item from the **Inventory** tab or the **Plugins** page and select **Stop sharing** or **Delete** on its page.

### Review plugins that members publish

Members on Team and Enterprise plans can publish a plugin they made to your organization's library with **Publish to org** on the plugin's page. You decide whether that's allowed and whether each request waits for your approval. [Publish a plugin to your organization](/docs/plugins/share#publish-a-plugin-to-your-organization) covers the member's side.

#### Set the publishing policy

The **Publishing** setting decides whether members can publish to your organization and whether each request waits for review. Set it under [**Policy** in **Organization settings**](https://claude.ai/admin-settings/skills?tab=policy). Owners and Primary Owners can change it, and on Enterprise so can members whose custom role includes managing the organization's libraries. The same setting covers skills and plugins, and it has these values:

| Publishing | What members can do |
| :- | :- |
| **Requires review** | Submit a plugin for review. Nothing reaches other members until a reviewer approves the request. |
| **Open** | Publish without review. Where your organization scans what members publish, the plugin goes live after the security scan passes. |
| **Off** | Nothing. **Publish to org** doesn't appear for members, and requests that were already waiting are hidden until you turn publishing back on. |

If nobody in your organization has chosen a **Publishing** value, your plan's default applies:

* **Team**: **Open**
* **Enterprise**: **Requires review**, or **Open** for some organizations
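
Once you know which **Publishing** value applies, what happens when a member tries to publish can be sketched as below. The function, its parameters, and the outcome strings are hypothetical.

```python
def publish_outcome(policy: str, scanning: bool, scan_passed: bool = False) -> str:
    """Hypothetical model of the three Publishing values."""
    if policy == "Off":
        return "unavailable"  # Publish to org doesn't appear
    if policy == "Requires review":
        return "waiting for review"
    if policy == "Open":
        # With scanning, the plugin goes live only after the scan passes.
        return "live" if not scanning or scan_passed else "not live"
    raise ValueError(f"unknown Publishing value: {policy}")


print(publish_outcome("Open", scanning=True))  # not live
```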

#### Review a request

Under **Requires review**, nothing reaches other members until a reviewer approves the request. To approve or deny a request, you need to be an Owner or Primary Owner. On Enterprise, a member whose custom role includes managing the organization's libraries can review requests too.

Requests to publish wait under [**Requests** in **Organization settings**](https://claude.ai/admin-settings/skills?tab=requests). You can't review a request you submitted yourself. A pending request that looks similar to other items in your organization is tagged **Possible duplicate**, and its review page lists up to three similar items, each with a **Compare** link.

To review a request:

**1. Open the request**

Open the request to see what the member submitted.

**2. Approve or deny**

Select **Approve** or **Deny**. You can't select **Approve** while the request's security scan is pending, or when the scan failed or couldn't run.

**3. Set availability or give a reason**

If you approve, choose the plugin's availability, as [Set availability](#set-availability) describes.

If you deny, enter a reason, which the member sees on their plugin's page. A denial closes that request, and the member can revise the plugin and submit a new one.

A plugin that a member published appears on the **Inventory** tab with your organization's other plugins. You [set its availability](#set-availability) there, and you can delete it from its menu.
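
The review rules depend on who you are, who submitted the request, and the state of the security scan. This sketch combines those checks. The classes, fields, and scan state strings are hypothetical.

```python
from dataclasses import dataclass


# Hypothetical types for illustration, not a Claude API.
@dataclass
class Member:
    id: str
    role: str  # for example "Owner", "Primary Owner", or a custom role name
    manages_libraries: bool = False  # custom role permission on Enterprise


@dataclass
class PublishRequest:
    submitter_id: str
    scan: str  # "pending", "failed", "could not run", or "passed"


def can_review(member: Member, request: PublishRequest, plan: str) -> bool:
    """Whether the member can approve or deny this request at all."""
    if member.id == request.submitter_id:
        return False  # you can't review a request you submitted yourself
    if member.role in ("Owner", "Primary Owner"):
        return True
    return plan == "Enterprise" and member.manages_libraries


def can_approve(member: Member, request: PublishRequest, plan: str) -> bool:
    """Whether Approve is selectable for this member."""
    scan_blocks = request.scan in ("pending", "failed", "could not run")
    return can_review(member, request, plan) and not scan_blocks


owner = Member(id="owner-1", role="Owner")
request = PublishRequest(submitter_id="member-7", scan="pending")
print(can_review(owner, request, "Team"))  # True
print(can_approve(owner, request, "Team"))  # False
```

The self-review check comes first, so even an Owner can't review a request they submitted themselves.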

### Limit to user groups on Enterprise

On Enterprise plans, you can give a user group its own availability for a plugin. For example, one team can get a plugin installed by default while the rest of the organization doesn't see it.

User groups are listed at **Organization settings > Groups**. Groups sync from your identity provider through SCIM, or you can add one on that page with **Add group**. If your organization has no groups, the picker shows **No groups in this organization.**

To set availability for a group, you need to be an Owner or Primary Owner, or hold a custom role with **Libraries** set to **Can manage** and **Identity & Access** set to **Can view**. Then:

**1. Open Inventory or Plugins**

Go to the [**Inventory**](https://claude.ai/admin-settings/skills?tab=inventory) tab of **Plugins & skills**, or to the **Plugins** page, in **Organization settings**.

**2. Open the plugin's menu**

Open the menu at the end of the plugin's row. **Default access** is the availability for the whole organization.

**3. Select Group access**

Select **Group access…**.

**4. Choose the group and its availability**

Choose a group and the availability for it.

When a member falls under more than one setting for a plugin, these rules decide which one applies:

* **Group over organization**: the setting you choose for a group replaces the organization-wide setting for that group's members, even when the group's setting is stricter. A member who is only in a group set to **Not available** doesn't get a plugin that's **Required** organization-wide. You can also set a group to **Installed by default** or **Required** for a plugin that's **Not available** organization-wide
* **Several groups**: when a member is in several groups with different settings for a plugin, the most permissive setting applies, in this order: **Required**, **Installed by default**, **Available to install**, **Not available**
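
These two rules can be sketched as a short function. The function, group names, and data shapes are hypothetical and aren't part of any Claude API. The sketch also assumes that a group with no setting for the plugin is ignored.

```python
# Least to most permissive.
PERMISSIVENESS = [
    "Not available",
    "Available to install",
    "Installed by default",
    "Required",
]


# Hypothetical helper for illustration, not a Claude API.
def effective_availability(
    org_default: str,
    group_settings: dict[str, str],
    member_groups: list[str],
) -> str:
    """Return the availability that applies to one member for one plugin."""
    # Assumption: groups with no setting for this plugin are ignored.
    applicable = [group_settings[g] for g in member_groups if g in group_settings]
    if not applicable:
        return org_default  # no group setting, so Default access applies
    # Group settings replace the organization-wide one, even when stricter.
    # Among several groups, the most permissive setting wins.
    return max(applicable, key=PERMISSIVENESS.index)


# Hypothetical groups for a plugin that's Required organization-wide.
groups = {"contractors": "Not available", "design": "Installed by default"}
print(effective_availability("Required", groups, ["contractors"]))  # Not available
print(effective_availability("Required", groups, ["contractors", "design"]))  # Installed by default
print(effective_availability("Required", groups, []))  # Required
```

The organization-wide setting isn't part of the comparison once a group setting applies, which is why a stricter group setting can override **Required**.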

Team plans have no group setting, but you can still pilot a plugin with a few people before everyone gets it. With [**User-created skills** or **Members can create plugins**](#control-what-members-add-themselves) turned on, upload the plugin to your own account from [your plugins](https://claude.ai/customize/plugins/yours) with **Add > Upload plugin**. Then [share it with specific people](/docs/plugins/share#share-a-plugin-with-specific-people). When the pilot is done, add the plugin for the organization and set its availability.

## Track usage in your organization

Members on Team and Enterprise plans see usage figures on a plugin's or skill's own page, as [how a plugin is used in your organization](/docs/plugins/overview#track-plugin-usage-in-your-organization) describes. The [**Inventory** tab or the **Plugins** page](https://claude.ai/admin-settings/skills?tab=inventory) in **Organization settings** adds one view across all of them. To find which items people use, read the **Users (30d)** column or sort by **Most users**:

* **Users (30d)**: the number of distinct people in your organization who used the item in the last 30 days. A dash means there's no data for the item, not that nobody used it
* **Most users**: a **Sort** option that puts the most-used items first

From the **Inventory** tab, an item's page also shows **Users (30d)** and **Activity (30d)**, the number of times the item was used in the last 30 days. These are the same figures members see when they open the item themselves.
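
To show how **Users (30d)** differs from **Activity (30d)**, and why a dash isn't zero, this sketch computes both from made-up usage events. The event format and function name are hypothetical.

```python
from datetime import date, timedelta
from typing import Optional

Event = tuple[str, date]  # hypothetical shape: (person, day the item was used)


def usage_30d(events: Optional[list[Event]], today: date) -> Optional[tuple[int, int]]:
    """Return (users, activity), or None when there's no data (the dash)."""
    if events is None:
        return None
    # Keep the events from the last 30 days.
    start = today - timedelta(days=30)
    recent = [person for person, day in events if start < day <= today]
    return len(set(recent)), len(recent)  # distinct people, total uses


# Made-up sample data.
today = date(2025, 6, 30)
events = {
    "plugin-a": [
        ("ana", date(2025, 6, 28)),
        ("ana", date(2025, 6, 29)),
        ("ben", date(2025, 6, 10)),
        ("cho", date(2025, 4, 1)),  # outside the window
    ],
    "plugin-b": None,  # no data
    "plugin-c": [],  # data exists, but nobody used it
}
stats = {name: usage_30d(e, today) for name, e in events.items()}
print(stats["plugin-a"])  # (2, 3)
print(stats["plugin-b"])  # None
print(stats["plugin-c"])  # (0, 0)
```

One person who uses an item many times raises **Activity (30d)** but counts once toward **Users (30d)**.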

## Related organization controls

You control connectors, Claude Code policy, monitoring, and directory submissions separately from plugin availability. These pages cover each one, along with organization-wide rollout and how directory review works:

* [Roll out a plugin to your whole organization](/docs/plugins/org-rollout): reach members in claude.ai and Cowork and developers in the Claude Code command line with one plugin
* [Manage Claude Code plugins for your organization](https://code.claude.com/docs/en/plugins/org): allowlist marketplaces, force-install plugins, and turn account sync on or off for the command line with managed settings
* [**Organization settings > Connectors**](https://claude.ai/admin-settings/connectors): choose which connectors members can add, including a plugin's bundled connectors
* [Monitoring](/docs/cowork/monitoring): export members' Cowork activity to your OpenTelemetry collector
* [Prepare for review](/docs/directory/publish#prepare-for-review): see how Anthropic checks plugins listed in the directory, with automated validation and a security scan on every version, when you're deciding whether to keep the directory as a source
* [Publish to the directory](/docs/directory/publish): submit a plugin for a public listing through the developer portal, which the **Directory** item in organization settings opens for members with permission to submit