# Plugin structure and testing
Source: https://claude.com/docs/plugins/build

Reference for the plugin folder: what each file is, the manifest fields every app reads, bundling an MCP connector with its skill, and testing on each app.

A plugin is a folder that packages skills, MCP connectors, commands, and agents, in any combination, so that people add them together. This page is the reference for that folder: what each file is and contains, the manifest fields every app reads, how an MCP connector and its skill fit together, and how to test the plugin on claude.ai, in Cowork, and in Claude Code.

[Build your first plugin](/docs/plugins/quickstart) walks you through making one end to end.

> [!NOTE]
>
> * If you want a plugin for your own use without writing files, see [Create a plugin with Claude](/docs/plugins/create-with-claude), which makes one from a conversation
> * If you're building for Claude Code only, see its [plugin authoring docs](https://code.claude.com/docs/en/plugins/create). Claude Code supports more component types than the other surfaces, and those docs are the full reference for anything Claude Code-only
> * If you're deciding which pieces your plugin needs, see [Decide what to include in your plugin](/docs/connectors/building/what-to-build)

## Lay out the plugin folder

A plugin folder has a manifest at `.claude-plugin/plugin.json` and any combination of component directories beside it.

### Folder layout

Put only the manifest inside `.claude-plugin/`. Everything else goes at the plugin's top level.
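
You can check this rule locally before you package the plugin. This is a minimal sketch; `layout_problems` is a hypothetical helper, not part of any Claude tool, and it checks only where the manifest sits.

```python theme={null}
from pathlib import Path


def layout_problems(root: Path) -> list[str]:
    """Return layout mistakes in a plugin folder (hypothetical helper)."""
    meta = root / ".claude-plugin"
    if not (meta / "plugin.json").is_file():
        return ["missing .claude-plugin/plugin.json"]
    # Anything other than the manifest belongs at the plugin's top level.
    return [
        f"move {entry.name} out of .claude-plugin/"
        for entry in sorted(meta.iterdir())
        if entry.name != "plugin.json"
    ]
```

Call it with the plugin folder, for example `layout_problems(Path("expense-reports"))`. An empty list means the manifest is in place and alone.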

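The example plugin in this section, `expense-reports`, has one of each file that chat, Cowork, and Claude Code all load, plus the README and license the directory requires. The `expense-reports/` folder holds:

* The manifest, `.claude-plugin/plugin.json`
* A skill, `skills/file-expense/SKILL.md`, with `references/categories.md` and `scripts/total.py` beside it
* A command file under `commands/`
* The connector reference, `.mcp.json`
* A README and a `LICENSE` file

The rest of this section explains what each file is for and gives a minimal example. Components that only some apps load, such as agents and hooks, are listed in [Check what each app loads](#check-what-each-app-loads).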

The manifest identifies the plugin to every app and to Anthropic's directory. The directory accepts a plugin only with its manifest at `.claude-plugin/plugin.json`. To publish the plugin in Anthropic's directory, you also need [a README and a license](/docs/plugins/pre-submission-checklist#readme-and-license); the end of this section describes what each needs.

Its `name` is the plugin's permanent identity: people install and refer to the plugin by this value, so make it specific to your product and never change it after release. Change `displayName` when you want a different label.

This manifest has the fields that every app and the directory read:

```json theme={null}
{
  "name": "expense-reports",
  "displayName": "Expense Reports",
  "version": "1.0.0",
  "description": "File, track, and approve expense reports from a conversation, using your finance system's connector and your company's approval rules.",
  "author": { "name": "Example Corp", "url": "https://example.com" },
  "license": "MIT"
}
```

A skill is a `SKILL.md` file in its own folder under `skills/`, and the folder name matches the skill's `name` field. Claude decides when to load the skill from its `description`, so write the description as the situations a user would be in. Skills load in chat, Cowork, and Claude Code.

This skill files an expense from a receipt:

```markdown theme={null}
---
name: file-expense
description: File an expense report. Use when the user mentions a receipt, reimbursement, or expense, or asks to submit spending for approval.
---

To file an expense:

1. Read the amount, date, merchant, and currency from the receipt.
2. Call the expenses connector's `create_report` tool with those fields.
3. Reply with the report number and its approval status.
```
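
A rename can leave the folder name and the `name` field out of step. This sketch lists the skill folders where they differ. Both helpers are hypothetical, and the parser assumes flat, unquoted `key: value` frontmatter like the example above rather than full YAML.

```python theme={null}
from pathlib import Path


def read_frontmatter(text: str) -> dict[str, str]:
    """Parse flat `key: value` lines between the `---` markers (hypothetical helper)."""
    lines = text.splitlines()
    if not lines or lines[0].strip() != "---":
        return {}
    fields = {}
    for line in lines[1:]:
        if line.strip() == "---":  # closing marker ends the frontmatter
            break
        # Assumption: one unquoted value per line, no nested YAML.
        key, sep, value = line.partition(":")
        if sep:
            fields[key.strip()] = value.strip()
    return fields


def mismatched_skills(root: Path) -> list[str]:
    """Return skill folders whose name differs from their `name` field (hypothetical helper)."""
    mismatches = []
    for skill_md in sorted(root.glob("skills/*/SKILL.md")):
        name = read_frontmatter(skill_md.read_text(encoding="utf-8")).get("name")
        if name != skill_md.parent.name:
            mismatches.append(skill_md.parent.name)
    return mismatches
```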

A skill folder can hold [supporting files](/docs/skills/how-to#add-resources) that are too detailed for `SKILL.md`:

* `references/` for documentation Claude reads when needed
* `assets/` for templates, images, and data files
* `scripts/` for code

Mention each file in `SKILL.md` so Claude knows when to load it, for example "Pick the category from `references/categories.md`".

This reference file lists the expense categories:

```markdown theme={null}
# Expense categories

- Travel: flights, hotels, taxis, and mileage
- Meals: client meals and team events
- Software: subscriptions and licenses
```
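
One way to catch a supporting file that `SKILL.md` never mentions is to search the skill's text for each file's path. In this sketch, `unmentioned_files` is a hypothetical helper, and it assumes you mention files by their path relative to the skill folder, as in `references/categories.md`.

```python theme={null}
from pathlib import Path


def unmentioned_files(skill_dir: Path) -> list[str]:
    """Return supporting files that SKILL.md never names (hypothetical helper)."""
    text = (skill_dir / "SKILL.md").read_text(encoding="utf-8")
    missing = []
    for folder in ("references", "assets", "scripts"):
        base = skill_dir / folder
        if not base.is_dir():  # each supporting folder is optional
            continue
        for path in sorted(base.rglob("*")):
            # Assumption: files are mentioned by path relative to the skill folder.
            relative = path.relative_to(skill_dir).as_posix()
            if path.is_file() and relative not in text:
                missing.append(relative)
    return missing
```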

A skill can include scripts in a `scripts/` folder next to `SKILL.md`.

In `SKILL.md`, refer to a script by its path under `${CLAUDE_SKILL_DIR}`, for example `python3 ${CLAUDE_SKILL_DIR}/scripts/total.py receipts.csv`. [Add scripts](/docs/skills/how-to#add-scripts) explains how each app resolves that path.

This script totals the amounts in a CSV file of receipts:

```python theme={null}
import csv
import sys

with open(sys.argv[1], newline="") as f:
    total = sum(float(row["amount"]) for row in csv.DictReader(f))
print(f"{total:.2f}")
```
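
A typo in a script path is easy to miss until the skill runs. This sketch finds `${CLAUDE_SKILL_DIR}` paths that don't point at a file. It assumes the variable stands for the folder that holds `SKILL.md` and that paths contain no spaces; `broken_script_paths` is a hypothetical helper.

```python theme={null}
import re
from pathlib import Path

# Assumption: paths use only letters, digits, underscores, dots, slashes, and hyphens.
SCRIPT_REF = re.compile(r"\$\{CLAUDE_SKILL_DIR\}/([\w./-]+)")


def broken_script_paths(skill_dir: Path) -> list[str]:
    """Return referenced paths with no matching file (hypothetical helper)."""
    text = (skill_dir / "SKILL.md").read_text(encoding="utf-8")
    # Drop a sentence-ending period that the pattern may have captured.
    paths = [match.rstrip(".") for match in SCRIPT_REF.findall(text)]
    # Assumption: CLAUDE_SKILL_DIR is the folder that holds SKILL.md.
    return [path for path in paths if not (skill_dir / path).is_file()]
```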

A command is a single Markdown file under `commands/` with a `description` in its frontmatter. In Cowork and Claude Code, you run it by typing its name, here `/expense-reports:summarize`. In chat, a command loads as a skill, and Claude applies it when the task fits.

This command summarizes a month's expenses:

```markdown theme={null}
---
description: Summarize this month's expense reports
---

List this month's expense reports with their totals and approval status, then summarize them in three sentences.
```
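
To preview what people will type, you can build the names from the manifest and the files. This sketch assumes the name after the colon is the command's file name without `.md`, so a file named `summarize.md` would give `/expense-reports:summarize`; `slash_commands` is a hypothetical helper.

```python theme={null}
import json
from pathlib import Path


def slash_commands(root: Path) -> list[str]:
    """List command names as /plugin:command (hypothetical helper)."""
    manifest_path = root / ".claude-plugin" / "plugin.json"
    plugin = json.loads(manifest_path.read_text(encoding="utf-8"))["name"]
    # Assumption: the command name is the Markdown file name without its extension.
    return [f"/{plugin}:{path.stem}" for path in sorted(root.glob("commands/*.md"))]
```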

`.mcp.json` at the plugin root references your remote MCP server by URL. On claude.ai and in Cowork, the entry is listed under **Connectors** on the plugin's page, where each user adds or connects it and signs in through your server's OAuth flow. Claude Code loads it with the plugin.

Don't put API keys or other secrets in this file, because every person who installs the plugin receives its files.

This `.mcp.json` points at the expenses server:

```json theme={null}
{
  "mcpServers": {
    "expenses": {
      "type": "http",
      "url": "https://mcp.example.com/mcp"
    }
  }
}
```
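
A quick scan can flag likely secrets before you share the plugin. This is a heuristic sketch that looks only at key names: the keyword list, the `suspect_keys` helper, and the `headers` entry in the sample are assumptions for illustration.

```python theme={null}
import re

# Assumption: these words in a key name suggest a credential.
SUSPECT = re.compile(r"token|secret|password|api[_-]?key|authorization", re.IGNORECASE)


def suspect_keys(node: object, path: str = "") -> list[str]:
    """Walk parsed JSON and return paths of suspicious keys (hypothetical helper)."""
    found = []
    if isinstance(node, dict):
        for key, value in node.items():
            child = f"{path}.{key}" if path else key
            if SUSPECT.search(key):
                found.append(child)
            found.extend(suspect_keys(value, child))
    elif isinstance(node, list):
        for index, value in enumerate(node):
            found.extend(suspect_keys(value, f"{path}[{index}]"))
    return found


# Hypothetical config with a credential pasted into a header.
leaky = {
    "mcpServers": {
        "expenses": {
            "type": "http",
            "url": "https://mcp.example.com/mcp",
            "headers": {"Authorization": "Bearer placeholder"},
        }
    }
}
print(suspect_keys(leaky))  # ['mcpServers.expenses.headers.Authorization']
```

An empty result doesn't prove the file is clean, because a secret can also sit in a value such as a URL's query string.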

A plugin loads without a README, but you need one to publish it: Anthropic's directory shows the README as the listing's description, and [validation](/docs/plugins/pre-submission-checklist#readme-and-license) blocks a submission that has none.

Write at least 40 words, not counting words inside code blocks, and say what the plugin does, how to use it, and what data it sends.

This README covers those three points:

```markdown theme={null}
# Expense Reports

File, track, and approve expense reports from a conversation with Claude.

## Use it

Attach a receipt and ask Claude to file it. Claude reads the amount, date,
and merchant, files the report through the Expense Reports connector, and
replies with the report number. Ask what's waiting on you to list the
reports that need your approval.

## Data

The plugin sends receipt details and report fields to your Example Corp
account through mcp.example.com. It stores nothing itself.
```
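
To estimate whether a README clears the 40-word minimum, count the words outside fenced code. This sketch assumes a word is a whitespace-separated token with at least one letter or digit, and that fences aren't nested. The directory's own counter may differ, so leave some margin. `prose_word_count` is a hypothetical helper.

```python theme={null}
import re

# Matches the opening or closing line of a fenced code block.
FENCE = re.compile(r"^\s*(`{3,}|~{3,})")


def prose_word_count(readme: str) -> int:
    """Count words outside fenced code blocks (hypothetical helper)."""
    count = 0
    in_code = False
    for line in readme.splitlines():
        if FENCE.match(line):
            in_code = not in_code  # assumption: fences aren't nested
        elif not in_code:
            # Assumption: bare markers such as "#" or "-" aren't words.
            count += sum(any(c.isalnum() for c in token) for token in line.split())
    return count


print(prose_word_count("# Expense Reports\n\nFile a report."))  # 5
```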

A plugin loads without a license, but you need one to publish it: Anthropic's directory doesn't list a plugin until it has a license, and [validation](/docs/plugins/pre-submission-checklist#readme-and-license) blocks a submission that has neither a `LICENSE` file nor a `license` field.

Add a `LICENSE` file to the plugin folder, or set `license` in `plugin.json`.
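
The either-or rule can be sketched as a small check. `has_license` is a hypothetical helper, and it assumes any non-empty `license` value counts.

```python theme={null}
import json
from pathlib import Path


def has_license(root: Path) -> bool:
    """Return True if a LICENSE file or a license field exists (hypothetical helper)."""
    if (root / "LICENSE").is_file():
        return True
    manifest_path = root / ".claude-plugin" / "plugin.json"
    manifest = json.loads(manifest_path.read_text(encoding="utf-8"))
    # Assumption: any non-empty value satisfies the rule.
    return bool(manifest.get("license"))
```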

> [!NOTE]
>
> The `expense-reports` example is a scaled-down set: the pieces that chat, Cowork, and Claude Code all load, plus the README and license that Anthropic's directory requires. For every other folder and field a plugin can contain, including the pieces only Claude Code loads, see [Plugin components](https://code.claude.com/docs/en/plugins/components) and the [manifest reference](https://code.claude.com/docs/en/plugins/manifest-reference) in the Claude Code docs.

### Check what each app loads

A plugin can carry more component types than the `expense-reports` example has, but not every Claude app loads all of them. Design for the most limited app you care about:

* **Skills and commands** load everywhere. In chat, a command loads as a skill that Claude applies when it fits
* **A remote MCP server** in `.mcp.json` appears under **Connectors** on the plugin's page in chat and Cowork, and works once the person adds or connects it there; Claude Code connects to it directly
* **Agents and hooks** load in Cowork and Claude Code. Chat ignores them without an error, except in a conversation that uses the [unified Claude experience](https://support.claude.com/en/articles/16761823-claude-cowork-and-chat-are-one-claude), which combines chat and Cowork
* **A local MCP server**, one the app starts as a command, loads in Claude Code and in Cowork sessions that run on the person's computer; chat ignores it
* **A top-level `bin/` directory** stops claude.ai and Cowork from installing the plugin at all
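
These rules can be sketched as a scan that reports what won't carry over to every app. It assumes agents and hooks live in top-level `agents/` and `hooks/` folders and that a local server's entry has a `command` key; `portability_notes` is a hypothetical helper.

```python theme={null}
import json
from pathlib import Path


def portability_notes(root: Path) -> list[str]:
    """Report components that some apps skip or reject (hypothetical helper)."""
    notes = []
    if (root / "bin").is_dir():
        notes.append("bin/: claude.ai and Cowork won't install the plugin")
    # Assumption: agents and hooks use these top-level folder names.
    for folder in ("agents", "hooks"):
        if (root / folder).is_dir():
            notes.append(f"{folder}/: chat ignores it outside the unified experience")
    mcp_path = root / ".mcp.json"
    if mcp_path.is_file():
        servers = json.loads(mcp_path.read_text(encoding="utf-8")).get("mcpServers", {})
        for name, server in servers.items():
            # Assumption: a "command" key marks a server the app starts locally.
            if "command" in server:
                notes.append(f"{name}: local server, chat ignores it")
    return notes
```

Only the `bin/` note blocks an install. The others describe components that some apps skip.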

[Plugin support by app](/docs/plugins/platform-support#compare-component-support-by-app) has the full table, including LSP servers, output styles, and `${user_config.*}` references, and compares where installs are stored and what an organization controls on each app.

### Start from an example

Anthropic's [knowledge-work-plugins](https://github.com/anthropics/knowledge-work-plugins) repository holds the role plugins listed in the directory, and each one is a working instance of this layout. The [productivity](https://github.com/anthropics/knowledge-work-plugins/tree/main/productivity) plugin is a compact one to read first. It has a short manifest, an `.mcp.json`, and four skills, with no build step. Most plugins need no build step either, because they're only Markdown and JSON.

Copy the example plugin's structure rather than its contents.

## Write the plugin

The examples in this section build a plugin named `expense-reports` for a fictional finance product whose MCP server is at `mcp.example.com`. If you plan to submit the plugin to Anthropic's directory, keep the [plugin pre-submission checklist](/docs/plugins/pre-submission-checklist) open while you write. The developer portal validates the manifest, README, license, and scripts when you submit, so building with those checks in mind helps validation pass the first time.

### Write the manifest

Create `.claude-plugin/plugin.json` with the fields every surface and the directory read:

```json theme={null}
{
  "name": "expense-reports",
  "displayName": "Expense Reports",
  "version": "1.0.0",
  "description": "File, track, and approve expense reports from a conversation, using your finance system's connector and your company's approval rules.",
  "author": { "name": "Example Corp", "url": "https://example.com" },
  "license": "MIT"
}
```

* **`name`**: the plugin's permanent identity. People install and refer to it by this value, so use lowercase words joined by hyphens, make it specific to your product, and never change it after release. Change `displayName` when you want a different label
* **`version`**: the release number people see for the plugin. Raise it on every release
* **`description`**: what people read about the plugin before they install it
* **`license`**: give it here or as a `LICENSE` file. The directory requires one or the other, and a README of at least 40 words
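
The `name` and `version` rules depend on the previous release, so one way to enforce them is to compare the new manifest with the last one you shipped. This sketch assumes versions are dot-separated integers such as `1.0.0` and that names may include digits; both helpers are hypothetical.

```python theme={null}
import re

# Lowercase words joined by hyphens. Assumption: digits are allowed.
NAME = re.compile(r"[a-z0-9]+(-[a-z0-9]+)*")


def parse_version(version: str) -> tuple[int, ...]:
    """Turn "1.10.0" into (1, 10, 0). Assumption: dot-separated integers only."""
    return tuple(int(part) for part in version.split("."))


def release_problems(previous: dict, current: dict) -> list[str]:
    """Compare a new manifest with the released one (hypothetical helper)."""
    problems = []
    if not NAME.fullmatch(current["name"]):
        problems.append("name isn't lowercase words joined by hyphens")
    if current["name"] != previous["name"]:
        problems.append("name changed; change displayName instead")
    if parse_version(current["version"]) <= parse_version(previous["version"]):
        problems.append("version wasn't raised")
    return problems


released = {"name": "expense-reports", "version": "1.9.0"}
candidate = {"name": "expense-reports", "version": "1.10.0"}
print(release_problems(released, candidate))  # []
```

Comparing integer tuples matters here: as plain strings, `1.10.0` sorts before `1.9.0`.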

If you have Claude Code installed, run `claude plugin validate ./expense-reports` from the folder's parent. It prints `✔ Validation passed` when the manifest and any component files parse, and names the field to fix when they don't. The [full manifest reference](https://code.claude.com/docs/en/plugins/manifest-reference) lists every optional field.

### Bundle an MCP connector with its skill

A plugin for your own product pairs two pieces: an MCP server that gives Claude your product's tools, and a skill that tells Claude when and how to use them. A connector alone leaves Claude to work out your workflow from tool names. The skill is where you put the sequence, the defaults, and what good output looks like.

Reference your server by URL in `.mcp.json` at the plugin root:

```json theme={null}
{
  "mcpServers": {
    "expenses": {
      "type": "http",
      "url": "https://mcp.example.com/mcp"
    }
  }
}
```

On claude.ai and in Cowork, that entry is listed under **Connectors** on the plugin's page, where the user [adds or connects it](/docs/plugins/overview#bundled-connectors) and signs in through your server's OAuth flow. On Team and Enterprise plans, an Owner adds the connector for the organization, and members then connect with their own account.

Don't put API keys or other secrets in this file, because every person who installs the plugin receives its files. If your server is already listed in the directory, use the same URL here, so that someone who has both your connector and your plugin sees one set of tools rather than two.
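
To keep the two URLs from drifting apart, you can compare them before each release. This sketch assumes an exact string match is the safe target, since this page doesn't say how near-matches are treated; `unlisted_urls` and the sample values are hypothetical.

```python theme={null}
def unlisted_urls(mcp_config: dict, listed_urls: set[str]) -> list[str]:
    """Return server URLs that differ from the listed ones (hypothetical helper)."""
    servers = mcp_config.get("mcpServers", {}).values()
    # Assumption: only an exact match counts, so a trailing slash is a difference.
    return [s["url"] for s in servers if "url" in s and s["url"] not in listed_urls]


listed = {"https://mcp.example.com/mcp"}
config = {"mcpServers": {"expenses": {"type": "http", "url": "https://mcp.example.com/mcp/"}}}
print(unlisted_urls(config, listed))  # ['https://mcp.example.com/mcp/']
```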

Then write the skill that uses the connector, at `skills/file-expense/SKILL.md`:

```markdown theme={null}
---
name: file-expense
description: File an expense report. Use when the user mentions a receipt, reimbursement, or expense, or asks to submit spending for approval.
---

To file an expense:

1. Ask for the receipt if the user hasn't attached one, and read the amount, date, merchant, and currency from it.
2. Call the expenses connector's `create_report` tool with those fields. Default the category from the merchant type; ask only if it's ambiguous.
3. If the amount is over the user's approval limit (check with `get_policy`), add their manager as approver before submitting.
4. Reply with the report number and its approval status. Don't paste the full API response.
```

Claude decides when to load the skill from the `description` line, so write it as the situations a user would be in, not as a summary of the file. [Create custom skills](/docs/skills/how-to) covers the frontmatter fields, resource files, scripts, and testing.
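
Because the skill names the server's tools in prose, renaming a tool can leave a step pointing at nothing. This sketch compares the names in the skill with the tools your server exposes. It assumes tool names are snake_case and written in backticks, as `create_report` and `get_policy` are; `unknown_tools` is a hypothetical helper, and you supply the tool list.

```python theme={null}
import re

# Assumption: tool names are lowercase snake_case, wrapped in backticks.
TOOL_NAME = re.compile(r"`([a-z]+(?:_[a-z]+)+)`")


def unknown_tools(skill_text: str, server_tools: set[str]) -> list[str]:
    """Return tool names in the skill that the server lacks (hypothetical helper)."""
    return sorted(set(TOOL_NAME.findall(skill_text)) - server_tools)


skill = "Call `create_report`, then check the limit with `get_policy`."
# Hypothetical server that exposes only one of the two tools.
print(unknown_tools(skill, {"create_report"}))  # ['get_policy']
```

The pattern also matches other snake_case terms, such as field names, so review the result rather than treating every match as an error.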

## Test the plugin on each surface

Test on each surface your users will use.

* **Claude Code**: run `claude --plugin-dir ./expense-reports` to start a session with the plugin loaded from your working copy. Each skill appears under the plugin's name, such as `/expense-reports:file-expense`, and `/mcp` shows the server's connection state
* **claude.ai and Cowork**: upload the plugin to your own account, then check each component:
  1. Zip the plugin folder. The archive can hold the folder as its single top-level entry or the folder's contents directly. If the upload says `plugin.json must be at .claude-plugin/plugin.json at the zip root (or inside a single top-level directory)`, the manifest is nested more than one folder deep or the archive has other files beside the plugin folder.
  2. In claude.ai, go to [your plugins](https://claude.ai/customize/plugins/yours), select **Add > Upload plugin**, and select the zip. The plugin then appears on your own account.
  3. Open a chat and ask Claude which skills it has from plugins.
  4. Open the plugin from [your plugins](https://claude.ai/customize/plugins/yours) and add or connect the bundled connector under **Connectors**.
  5. If your plugin has agents, start a Cowork task to confirm they load.
* **A team testing together**: push the folder to a Git repository set up as a [marketplace](https://code.claude.com/docs/en/plugins/create-marketplace) instead, and have each tester add it from **Add > Add marketplace** on [their plugins](https://claude.ai/customize/plugins/yours) with the repository URL, so everyone installs the same copy
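
The zip step for claude.ai and Cowork can be scripted. This sketch builds an archive with the plugin folder as its single top-level entry and checks the two layouts the upload accepts. Both helpers are hypothetical, and leaving out `.git` is an assumption about what you want to ship.

```python theme={null}
import zipfile
from pathlib import Path

MANIFEST = ".claude-plugin/plugin.json"


def zip_plugin(folder: Path, archive: Path) -> None:
    """Zip the folder as the archive's single top-level entry (hypothetical helper)."""
    with zipfile.ZipFile(archive, "w", zipfile.ZIP_DEFLATED) as zf:
        for path in sorted(folder.rglob("*")):  # includes dotfiles such as .mcp.json
            relative = path.relative_to(folder)
            # Assumption: version-control data shouldn't ship with the plugin.
            if path.is_file() and ".git" not in relative.parts:
                zf.write(path, (Path(folder.name) / relative).as_posix())


def manifest_is_reachable(archive: Path) -> bool:
    """Check for the manifest at the root or in one top-level folder (hypothetical helper)."""
    with zipfile.ZipFile(archive) as zf:
        names = zf.namelist()
    if MANIFEST in names:
        return True
    top_level = {name.split("/")[0] for name in names}
    return len(top_level) == 1 and f"{top_level.pop()}/{MANIFEST}" in names
```

Write the archive outside the plugin folder, for example `zip_plugin(Path("expense-reports"), Path("expense-reports.zip"))` from the folder's parent, so the zip doesn't include itself.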

Loading the plugin confirms only that its components appear, not that they help. To measure whether its skills improve Claude's output, write eval cases and run [`claude plugin eval`](https://code.claude.com/docs/en/plugin-evals) in Claude Code, which grades the results and compares them against a run without the plugin. To test one skill by itself on any surface, see [Measure whether the skill improves the output](/docs/skills/how-to#measure-whether-the-skill-improves-the-output).

Before you submit the plugin to the directory, run `claude plugin validate ./expense-reports`, then select **Validate** in the [developer portal](https://claude.ai/directory/manage). The portal runs every validation check, and [Run the checks before you submit](/docs/plugins/pre-submission-checklist#run-the-checks-before-you-submit) explains each result.

When a component is missing on one surface and present on another, look it up in [Check what each app loads](#check-what-each-app-loads) before debugging. For example, chat doesn't start a local server by design.

## Add Claude Code-only components

Claude Code loads everything on this page and also supports components the other apps skip, such as language servers, executables in `bin/`, per-user configuration prompts, output styles, and dependencies between plugins. A plugin that includes them still installs on claude.ai and in Cowork, with one exception: a top-level `bin/` directory blocks the install on both. The Claude Code docs cover [each component](https://code.claude.com/docs/en/plugins/components) and [testing and debugging](https://code.claude.com/docs/en/plugins/create#test-and-debug).

## Next steps

Once the plugin works, you can distribute it through your organization, your own marketplace, or the directory:

* [Manage plugins for your organization](/docs/plugins/admin): on Team and Enterprise plans, an Owner can make the plugin available or installed by default for members
* [Create a marketplace](https://code.claude.com/docs/en/plugins/create-marketplace): list the plugin in a Git repository's `marketplace.json`, which anyone you give the URL to can add from **Add > Add marketplace** on [their plugins](https://claude.ai/customize/plugins/yours) or from the Claude Code command line
* [Publish to the directory](/docs/directory/publish): submit the plugin from the [developer portal](https://claude.ai/directory/manage) so people on Free, Pro, Max, Ultra, Team, and Enterprise plans can find and add it on claude.ai. On paid plans, they can also add it in Cowork and use it in Claude Code. Anyone on a paid plan can submit without applying to a partner program first; on Team and Enterprise, an Owner submits