# Create a plugin with Claude
Source: https://claude.com/docs/plugins/create-with-claude

Make a plugin for your own workflow from claude.ai or the desktop app without writing files: choose Create with Claude and answer Claude's questions.

A [plugin](/docs/plugins/overview) packages skills, commands, and connectors. You can make one for yourself in claude.ai or the Claude desktop app without writing files: from [your plugins](https://claude.ai/customize/plugins/yours), select **Add > Create with Claude**, describe what you need, and save the plugin Claude produces to your account.

A plugin you create this way is for you. It lives on your account, and on a Team or Enterprise plan you can [share it](/docs/plugins/share) with specific people or your whole organization from its page. It isn't listed in Anthropic's directory; if you later want it listed, see [Submit a plugin you created with Claude](#submit-a-plugin-you-created-with-claude) at the end of this page.

> [!NOTE]
>
> * If you'd rather write the files yourself, see [Plugin structure and testing](/docs/plugins/build)
> * If you want to make a plugin available to everyone in your organization, see [Publish a plugin to your organization](/docs/plugins/share#publish-a-plugin-to-your-organization)

To begin, [start a new plugin from the Add menu](#start-from-the-add-menu), [describe it to Claude and save it](#describe-and-save-the-plugin), then [review the plugin Claude made](#review-what-claude-made).

## Create the plugin with Claude's help

When you create a plugin with Claude, you start a conversation from the **Add** menu on [your plugins](https://claude.ai/customize/plugins/yours), describe the task you want the plugin to handle, and save the plugin that Claude produces.

### Start from the Add menu

To start a new plugin:

**1. Open the Add menu**

In claude.ai, go to [your plugins](https://claude.ai/customize/plugins/yours). In the desktop app, select **Customize** in the sidebar and then **Plugins**; if the sidebar shows **Plugins** instead of **Customize**, select it directly. Then select **Add**.

**2. Choose how to create it**

Choose one of these:

* **Create with Claude**: start a new conversation, or a new Cowork task in the desktop app, with a request to create a plugin already filled in for you to send. Choose this when you can describe the task you want the plugin to handle but don't want to write skill files
* **Create a plugin**: fill in a form with the plugin's name and what it helps with, then write its skills, commands, and connectors in an editor. Choose this when you already know what each piece should say

If neither item appears in the **Add** menu, plugin creation isn't available on your account. Your organization can turn it off, and your IT department can also turn it off through its configuration of the desktop app. [Manage plugins for your organization](/docs/plugins/admin#control-what-members-add-themselves) covers the organization setting.

### Describe and save the plugin

After you choose **Create with Claude**, a conversation opens. You tell Claude what the plugin is for, and Claude assembles it as a `.plugin` file that you save to your account:

**1. Describe what the plugin is for**

Tell Claude the job the plugin should help with, in the same words you'd use to explain it to a colleague: the task, when it comes up, and what a good result looks like.

**2. Answer Claude's questions**

Answer Claude's follow-up questions, such as which of your connectors the plugin should use. You can change any of these choices later.

**3. Save the plugin Claude assembles**

Claude writes the skills and commands, includes the connectors you chose, and shows the result as a file card in the conversation. Select **Save plugin** on that card to add it to your account. It's then listed in [your plugins](https://claude.ai/customize/plugins/yours).

### Review what Claude made

Check the plugin before you rely on it:

**1. Open the plugin**

Go to [your plugins](https://claude.ai/customize/plugins/yours) and select the new plugin.

**2. Read what it contains**

Read the skills, commands, and connectors it contains.

**3. Sign in to its connectors**

Sign in to any bundled connector from the plugin's page.

**4. Try it on a real request**

Start a chat, or a Cowork task in the desktop app, with the kind of request the plugin is for, and check that Claude follows the plugin's skills.

## Use, disable, or remove your plugin

The plugin is on your account for the organization you created it in, so it's available in your chats, in Cowork, and in Claude Code as a synced plugin.

Open the plugin from [your plugins](https://claude.ai/customize/plugins/yours) to disable or remove it:

* **Disable it**: turn off the plugin's toggle, or select **Disable** in its menu, whichever the page shows
* **Remove it**: open its menu and select **Remove** or **Delete**, whichever the menu shows, to delete it from your account

To give the plugin to other people in your organization, see [Share a plugin with teammates](/docs/plugins/share). That page covers sharing with specific people and publishing to your organization's library, both available on Team and Enterprise plans.

## Submit a plugin you created with Claude

Anthropic's directory reads plugins from a GitHub repository, so a plugin that lives only on your account can't be submitted as it is. If you decide you want it listed, get its files from the conversation that created it and go through the normal submission route:

**1. Ask Claude for the plugin as a folder**

In the conversation where Claude made the plugin, ask for it "as a plugin folder I can push to GitHub for the directory". Download the zip Claude produces, and check that it has `.claude-plugin/plugin.json`, the `skills/` folder, a `README.md`, and a `LICENSE`.
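
If you'd rather not check by hand, this minimal sketch looks for those four items without unzipping. The helper name `missing_items` is hypothetical, and the sketch assumes the zip either holds the plugin files at its top level or wraps them in one folder.

```python
import sys
import zipfile

MANIFEST = ".claude-plugin/plugin.json"
REQUIRED_FILES = (MANIFEST, "README.md", "LICENSE")
REQUIRED_DIR = "skills/"


def missing_items(zip_source):
    """Hypothetical helper: return the expected paths the zip doesn't contain."""
    with zipfile.ZipFile(zip_source) as archive:
        names = archive.namelist()

    # Assumption: the zip may wrap everything in one folder, so treat the
    # folder that holds the manifest as the plugin root.
    root = next((n[: -len(MANIFEST)] for n in names if n.endswith(MANIFEST)), "")

    missing = [path for path in REQUIRED_FILES if root + path not in names]
    # Zips don't always store folder entries, so accept any path under skills/.
    if not any(n.startswith(root + REQUIRED_DIR) for n in names):
        missing.append(REQUIRED_DIR)
    return missing


if __name__ == "__main__":
    # Pass the path of each downloaded zip as an argument.
    for zip_path in sys.argv[1:]:
        print(zip_path, "missing:", missing_items(zip_path) or "nothing")
```

If anything is missing, ask Claude to add it and download the zip again.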

**2. Check the manifest and README**

Unzip the download and compare `plugin.json` with [Write the manifest](/docs/plugins/build#write-the-manifest). Claude may include fields the manifest doesn't use, and it leaves placeholders, such as your name, for you to fill in. If you have Claude Code installed, run `claude plugin validate` on the folder, as [Check the plugin on your machine](/docs/plugins/pre-submission-checklist#check-the-plugin-on-your-machine-optional) describes.
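
One way to catch leftover placeholders is to scan the manifest's text values, then run the validator if it's installed. This is a sketch under stated assumptions: the placeholder patterns are guesses at the wording Claude might leave, the helper names `find_placeholders` and `check_plugin` are hypothetical, and passing the folder as a positional argument to `claude plugin validate` is an assumption to confirm against your Claude Code version.

```python
import json
import re
import shutil
import subprocess
import sys
from pathlib import Path

# Assumption: typical placeholder wording. Adjust it to match your manifest.
PLACEHOLDER = re.compile(r"your[ _-]?name|\bTODO\b|example\.com|<[^>]+>", re.IGNORECASE)


def find_placeholders(value, path=""):
    """Hypothetical helper: return the JSON paths of strings that look like placeholders."""
    if isinstance(value, dict):
        return [
            hit
            for key, item in value.items()
            for hit in find_placeholders(item, f"{path}.{key}" if path else key)
        ]
    if isinstance(value, list):
        return [
            hit
            for index, item in enumerate(value)
            for hit in find_placeholders(item, f"{path}[{index}]")
        ]
    if isinstance(value, str) and PLACEHOLDER.search(value):
        return [path]
    return []


def check_plugin(folder):
    """Hypothetical helper: report likely placeholders, then run the validator if present."""
    manifest_path = Path(folder) / ".claude-plugin" / "plugin.json"
    manifest = json.loads(manifest_path.read_text(encoding="utf-8"))
    for field in find_placeholders(manifest):
        print(f"Review possible placeholder: {field}")

    claude = shutil.which("claude")
    if claude:
        # Assumption: the folder is passed as a positional argument.
        subprocess.run([claude, "plugin", "validate", str(folder)], check=False)


if __name__ == "__main__":
    # Pass the path of each unzipped plugin folder as an argument.
    for plugin_folder in sys.argv[1:]:
        check_plugin(plugin_folder)
```

Treat each match as a field to review rather than an error, because real text can match these patterns too.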

**3. Push and submit**

Push the folder to a public GitHub repository, then follow [Submit a plugin](/docs/plugins/submit).
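
The push itself is a standard sequence of Git commands, sketched here. It assumes Git is installed with your name and email configured, the folder isn't a Git repository yet, and you already created an empty public repository on GitHub. The helper names and the commit message are illustrative choices.

```python
import subprocess
import sys


def git_commands(remote_url):
    """Hypothetical helper: list the Git commands for a first push."""
    return [
        ["git", "init"],
        # Stages dot-prefixed folders such as .claude-plugin/ too, unless they are ignored.
        ["git", "add", "."],
        ["git", "commit", "-m", "Add plugin"],
        ["git", "branch", "-M", "main"],
        ["git", "remote", "add", "origin", remote_url],
        ["git", "push", "-u", "origin", "main"],
    ]


def push_folder(folder, remote_url):
    """Hypothetical helper: run each command in the folder, stopping at the first failure."""
    for command in git_commands(remote_url):
        subprocess.run(command, cwd=folder, check=True)


if __name__ == "__main__" and len(sys.argv) == 3:
    # Arguments: the unzipped plugin folder, then the repository URL.
    push_folder(sys.argv[1], sys.argv[2])
```

After the push, open the repository on GitHub and confirm that `.claude-plugin/plugin.json` is there before you submit.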

## Next steps

* [Plugins](/docs/plugins/overview#manage-installed-plugins): turn off, remove, or update plugins on your account
* [Plugin feature support across platforms](/docs/plugins/platform-support): check which of the plugin's components work in chat, Cowork, and Claude Code
* [Share a plugin with teammates](/docs/plugins/share): give the plugin to specific people or your organization