# Roll out a plugin to your whole organization
Source: https://claude.com/docs/plugins/org-rollout

Get your organization's plugin to members in claude.ai and Cowork and to developers in Claude Code by using organization settings and managed settings together.

You can roll out your organization's own plugin in two ways, and each route reaches different people:

* **Organization settings on claude.ai**: members get the plugin on their accounts, where chat and Cowork use it. Plugins you add this way stay private to your organization.
* **Claude Code managed settings**: Claude Code installs the plugin on developers' machines.

This page is for the person rolling out a plugin their organization built, on a Team or Enterprise plan.

> [!NOTE]
>
> * If you want to list a plugin publicly, see [Publish to the directory](/docs/directory/publish)
> * If you haven't built the plugin yet, see [Build your first plugin](/docs/plugins/quickstart) and [Plugin structure and testing](/docs/plugins/build)

## Choose a rollout route

The table compares organization settings on claude.ai with Claude Code managed settings on who receives the plugin and what each route asks of you.

| | Organization settings on claude.ai | Claude Code managed settings |
| :- | :- | :- |
| Who receives the plugin | Members, on their claude.ai account: in chat, in Cowork, and in Claude Code sessions that sync from that account | Claude Code on every machine that receives the settings |
| Where you set it up | [**Organization settings > Plugins & skills**](https://claude.ai/admin-settings/skills?tab=inventory), or **Plugins** if your organization settings list **Policy** as its own page | Server-managed settings, an MDM policy, or a `managed-settings.json` file |
| What you set | An availability for each plugin, such as **Installed by default** or **Required** | `extraKnownMarketplaces` to register your marketplace and `enabledPlugins` to install plugins from it |
| Access to your repository | Members need none. Organization sync reads the repository through your organization's GitHub or GitLab connection. | Each machine fetches the marketplace itself. For a private Git repository, it uses the Git credentials already on that machine. |
| Which components load | Depends on the surface. See [Plugin feature support across platforms](/docs/plugins/platform-support). | Every component |
| Full setup steps | [Manage plugins for your organization](/docs/plugins/admin) | [Manage Claude Code plugins for your organization](https://code.claude.com/docs/en/plugins/org) in the Claude Code docs |

A plugin on a member's account reaches Claude Code as a synced plugin in two places: in Cowork, and in terminal sessions on Claude Code v2.1.273 or later where the member signs in with their claude.ai account. [Plugins synced from claude.ai](https://code.claude.com/docs/en/plugins/loading#synced-plugins) has the sign-in and timing rules. For developers whose terminal sessions don't sync from a claude.ai account, use managed settings.
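
If you keep an inventory of developer machines, you can use these two conditions to estimate who needs managed settings. This is a minimal sketch that checks only the sign-in and the version, not the fuller rules on the linked page. The function names are hypothetical, and it assumes plain dotted version numbers.

```python
# Earliest Claude Code version whose terminal sessions receive synced plugins.
MIN_SYNC_VERSION = (2, 1, 273)


def parse_version(text: str) -> tuple[int, ...]:
    """Turn "v2.1.273" or "2.1.273" into (2, 1, 273).

    Hypothetical helper. Assumption: the version has only numeric parts.
    """
    return tuple(int(part) for part in text.lstrip("v").split("."))


def needs_managed_settings(signed_in_with_claude_ai: bool, version: str) -> bool:
    """Return True when a terminal session won't get the synced plugin.

    Hypothetical helper. It ignores any other sign-in or timing rules.
    """
    syncs = signed_in_with_claude_ai and parse_version(version) >= MIN_SYNC_VERSION
    return not syncs


print(needs_managed_settings(True, "v2.1.273"))  # False
print(needs_managed_settings(True, "v2.1.30"))  # True
```

The sketch compares versions as tuples of integers because a string comparison would rank `2.1.30` above `2.1.273`.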

## Roll out through both routes

Use both routes when the plugin is for people in chat and Cowork and also for developers whose Claude Code sessions don't sync from a claude.ai account.

**1. Lay out the repository as a marketplace**

Put the plugin in a Git repository with a `.claude-plugin/marketplace.json` that lists it. You use the same repository for both routes. [Create a marketplace](https://code.claude.com/docs/en/plugins/create-marketplace) in the Claude Code docs covers the format.
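
As a rough starting point, this sketch writes a marketplace file that lists one plugin stored in the same repository. The `name`, `owner`, `plugins`, and `source` fields are assumptions to confirm against the linked format, and `acme-tools`, `code-review`, and `write_marketplace` are hypothetical names.

```python
import json
import tempfile
from pathlib import Path


def write_marketplace(repo: Path, name: str, owner: str, plugins: dict[str, str]) -> Path:
    """Write .claude-plugin/marketplace.json and return its path.

    Hypothetical helper. `plugins` maps each plugin name to its folder,
    relative to the repository root.
    """
    # Assumption: these field names match the marketplace format.
    manifest = {
        "name": name,
        "owner": {"name": owner},
        "plugins": [
            {"name": plugin, "source": folder} for plugin, folder in plugins.items()
        ],
    }
    path = repo / ".claude-plugin" / "marketplace.json"
    path.parent.mkdir(parents=True, exist_ok=True)
    path.write_text(json.dumps(manifest, indent=2) + "\n", encoding="utf-8")
    return path


# Write into a throwaway folder; pass your repository's root instead.
with tempfile.TemporaryDirectory() as tmp:
    written = write_marketplace(
        Path(tmp),
        name="acme-tools",  # hypothetical marketplace name
        owner="Acme Platform Team",  # hypothetical owner
        plugins={"code-review": "./plugins/code-review"},  # hypothetical plugin
    )
    print(written.read_text(encoding="utf-8"))
```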

**2. Check the repository against the organization sync rules**

Organization sync is stricter than Claude Code about the repository's visibility and about which plugin source types it accepts, and it rejects a plugin with a top-level `bin/` directory. Check [the plugin sources that organization sync accepts](/docs/plugins/org-sync#plugin-sources-that-organization-sync-accepts) before you continue.
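
You can catch the `bin/` rule locally before you sync. This minimal sketch checks only that rule, not visibility or source types. It assumes each entry in `marketplace.json` has a `name` and a `source`, and that a string `source` is a path inside the repository. The function name is hypothetical.

```python
import json
from pathlib import Path


def plugins_with_top_level_bin(repo: Path) -> list[str]:
    """List plugins in the repository that have a top-level bin/ directory.

    Hypothetical helper. It doesn't check visibility or source types.
    """
    manifest_path = repo / ".claude-plugin" / "marketplace.json"
    manifest = json.loads(manifest_path.read_text(encoding="utf-8"))

    flagged = []
    # Assumption: entries live under "plugins" with "name" and "source" keys.
    for plugin in manifest["plugins"]:
        source = plugin["source"]
        # Assumption: a string source is a path relative to the repository root.
        # Other source types point elsewhere, so they can't be inspected here.
        if isinstance(source, str) and (repo / source / "bin").is_dir():
            flagged.append(plugin["name"])
    return flagged
```

Call `plugins_with_top_level_bin(Path("."))` from the repository root, for example in CI, and fail the build when the list isn't empty. A nested directory such as `scripts/bin/` isn't flagged, because the rule names the top level only.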

**3. Sync the repository from organization settings**

In [**Organization settings > Plugins & skills**](https://claude.ai/admin-settings/skills?tab=inventory), add the repository as [Add your own plugins](/docs/plugins/admin#add-your-own-plugins) describes, then [set each plugin's availability](/docs/plugins/admin#set-availability). If your organization settings list **Policy** as its own page, do both from **Plugins** instead.

**4. Register the same marketplace in managed settings**

Set `extraKnownMarketplaces` and `enabledPlugins` as [Pre-install and require plugins](https://code.claude.com/docs/en/plugins/org#pre-install-and-require-plugins) describes. To limit developers to your marketplace, see [Restrict what users can install](https://code.claude.com/docs/en/plugins/org#restrict-what-users-can-install).
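
This sketch shows how the two keys might fit together for a marketplace hosted on GitHub. The nested `source` object and the `plugin@marketplace` key format are assumptions to confirm against the linked page, and the marketplace, repository, plugin, and function names are hypothetical.

```python
import json


def build_managed_settings(marketplace: str, repo: str, plugins: list[str]) -> dict:
    """Build the plugin-related part of the managed settings (hypothetical helper)."""
    return {
        # Registers the marketplace.
        # Assumption: this is the shape for a GitHub-hosted marketplace.
        "extraKnownMarketplaces": {
            marketplace: {"source": {"source": "github", "repo": repo}},
        },
        # Installs plugins from it.
        # Assumption: keys take the form plugin@marketplace.
        "enabledPlugins": {f"{plugin}@{marketplace}": True for plugin in plugins},
    }


settings = build_managed_settings(
    marketplace="acme-tools",  # hypothetical marketplace name
    repo="acme/claude-plugins",  # hypothetical GitHub repository
    plugins=["code-review"],  # hypothetical plugin name
)
print(json.dumps(settings, indent=2))
```

Passing the marketplace name once keeps both keys pointing at the same marketplace. Merge the output into whichever delivery method you use: server-managed settings, an MDM policy, or a `managed-settings.json` file.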

**5. Confirm on each surface**

* **In claude.ai**: as a member, open [**Customize > Plugins**](https://claude.ai/customize/plugins) and check that the plugin appears there. If the sidebar shows **Plugins** instead, open **Plugins**.
* **On a developer's machine**: start Claude Code, run `/plugin`, and check that it lists the marketplace and the plugin.

### If a developer has the plugin from both routes

A developer can end up with the plugin from both routes. Claude Code loads only one plugin per name, so it loads the copy that managed settings install and reports the synced copy as not loaded, as [Name conflicts](https://code.claude.com/docs/en/plugins/loading#name-conflicts) describes.
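
To predict what a developer sees, you can model the rule for these two routes. This is an illustration of the behavior, not Claude Code's own logic, and it ignores plugins from any other source. The function and plugin names are hypothetical.

```python
def resolve_plugins(
    managed: set[str], synced: set[str]
) -> tuple[dict[str, str], list[str]]:
    """Return which copy loads for each name, plus synced copies that don't load.

    Hypothetical model. Assumption: these two routes are the only sources.
    """
    loaded = {name: "synced" for name in synced}
    # One plugin per name: the managed copy replaces the synced one.
    loaded.update({name: "managed" for name in managed})
    not_loaded = sorted(managed & synced)
    return loaded, not_loaded


# Hypothetical plugin names.
loaded, not_loaded = resolve_plugins(
    managed={"code-review"},
    synced={"code-review", "meeting-notes"},
)
print(loaded["code-review"])  # managed
print(loaded["meeting-notes"])  # synced
print(not_loaded)  # ['code-review']
```

A synced copy reported as not loaded is expected in this case and doesn't mean the rollout failed.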

## Build one repository for both audiences

One plugin folder can serve both audiences, because each surface skips the components it doesn't load. Check each component you include against [Plugin feature support across platforms](/docs/plugins/platform-support) before you promise a behavior to people who only use chat.
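
One way to make that check repeatable is to record what each surface loads and compare it with what your plugin ships. In this sketch the function, component, and surface names are hypothetical placeholders, not real support data. Fill in the table from the linked page.

```python
def skipped_by_surface(
    shipped: set[str], loads: dict[str, set[str]]
) -> dict[str, list[str]]:
    """For each surface, list the shipped components it skips (hypothetical helper)."""
    return {surface: sorted(shipped - loaded) for surface, loaded in loads.items()}


# Placeholder values only. Replace them with the real support table.
LOADS = {
    "surface-1": {"component-a"},
    "surface-2": {"component-a", "component-b"},
}

report = skipped_by_surface({"component-a", "component-b"}, LOADS)
print(report)  # {'surface-1': ['component-b'], 'surface-2': []}
```

Any behavior that depends on a component in a surface's skipped list isn't available to people on that surface.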

## Update a plugin you've rolled out

You release an update by pushing to the repository. How the update reaches people depends on the route.

### Update through organization settings

Organization sync reads the repository's default branch, and members get the new version after the marketplace syncs. The marketplace syncs when an Owner selects **Re-sync** or, with **Sync automatically** on, when someone pushes to the default branch. Nothing syncs on a schedule. Organization sync doesn't read tags, so a tag by itself releases nothing.
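
These triggers can be summarized as a small decision function. It's an illustration of the rules, not a real API: the function name and event names are hypothetical, and it assumes the default branch is `main`.

```python
def triggers_sync(
    event: str,
    *,
    sync_automatically: bool,
    ref: str = "",
    default_branch: str = "main",  # assumption: adjust to your repository
) -> bool:
    """Return True when the event syncs the marketplace (hypothetical model)."""
    if event == "re-sync":  # an Owner selects Re-sync
        return True
    if event == "push":
        # Only the default branch counts; other branches and tags don't match.
        return sync_automatically and ref == f"refs/heads/{default_branch}"
    return False  # nothing else syncs, including a schedule


print(triggers_sync("push", sync_automatically=True, ref="refs/heads/main"))  # True
print(triggers_sync("push", sync_automatically=True, ref="refs/tags/v1.2.0"))  # False
print(triggers_sync("push", sync_automatically=False, ref="refs/heads/main"))  # False
```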

**Re-sync** syncs the marketplace now, so members get the version on the default branch without waiting for a push. To re-sync:

**1. Open your marketplaces**

Go to [**Organization settings > Plugins & skills > Marketplaces**](https://claude.ai/admin-settings/skills?tab=marketplaces). If your organization settings list **Policy** as its own page, open **Marketplaces** instead.

**2. Re-sync the marketplace**

Open the menu in the marketplace's row and select **Re-sync**, or **Check for updates** if the menu shows that instead.

**3. Retry if you synced recently**

If you see **You synced recently**, wait the number of seconds the message gives, then select **Re-sync** or **Check for updates** again.

### Update through managed settings

Claude Code refreshes a marketplace and updates the plugins installed from it when auto-update is on for that marketplace. [Set update policy](https://code.claude.com/docs/en/plugins/org#set-update-policy) covers turning it on for your fleet.

If your `plugin.json` sets `version`, raise it with every release, because Claude Code compares that value to decide whether an installed plugin has an update.
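
A release check can catch a forgotten version bump. This minimal sketch compares the previous and current contents of `plugin.json`, assuming plain dotted versions such as `1.4.0`. The function name is hypothetical, and the comparison isn't necessarily the one Claude Code uses.

```python
import json


def release_version_ok(previous_manifest: str, current_manifest: str) -> bool:
    """Return False when plugin.json sets a version that wasn't raised.

    Hypothetical helper. Both arguments are the text of plugin.json.
    """
    old = json.loads(previous_manifest).get("version")
    new = json.loads(current_manifest).get("version")
    if old is None or new is None:
        return True  # nothing to compare

    def parts(version: str) -> tuple[int, ...]:
        # Assumption: numeric parts only, with no pre-release suffix.
        return tuple(int(part) for part in version.split("."))

    return parts(new) > parts(old)


print(release_version_ok('{"version": "1.9.0"}', '{"version": "1.10.0"}'))  # True
print(release_version_ok('{"version": "1.4.0"}', '{"version": "1.4.0"}'))  # False
```

In CI, you can read the previous manifest with `git show <last-release-commit>:<path-to-plugin.json>` and fail the build when the function returns `False`.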

## Next steps

* [Sync your organization's plugins from a repository](/docs/plugins/org-sync): check your repository and plugin sources against the rules organization sync enforces
* [Manage plugins for your organization](/docs/plugins/admin): set availability for everyone or for user groups, and control what members can add themselves
* [Manage Claude Code plugins for your organization](https://code.claude.com/docs/en/plugins/org): set the managed-settings keys and deliver them to developers' machines