# Sync your organization's plugins from a repository
Source: https://claude.com/docs/plugins/org-sync

Learn how to distribute your organization's plugins from a GitHub or GitLab repository through organization settings, including repository requirements and GitLab setup.

You can distribute your organization's own plugins by syncing a Git repository that holds them to [**Plugins & skills** or **Plugins**](https://claude.ai/admin-settings/skills?tab=inventory) in **Organization settings**. Members then find those plugins, with the availability you set, under [**Customize > Plugins**](https://claude.ai/customize/plugins). If a member's sidebar shows **Plugins** in place of **Customize**, the plugins appear under **Plugins** instead.

This page is for the Owner who adds the repository and for the engineer who maintains it. It covers the requirements the repository and its plugin entries must meet for the sync to accept them.

> [!NOTE]
>
> * If you're choosing who gets each plugin once the repository syncs, see [Manage plugins for your organization](/docs/plugins/admin#set-availability)
> * If you're writing the `marketplace.json` file, see [Create a marketplace](https://code.claude.com/docs/en/plugins/create-marketplace) in the Claude Code docs

To get started, check [how organization sync gets access to your repository](#give-organization-sync-access-to-your-repository) for your Git host, then check your `marketplace.json` against [the plugin sources that organization sync accepts](#plugin-sources-that-organization-sync-accepts).

## Give organization sync access to your repository

Members don't need access to the repository themselves, and their Git credentials aren't involved. Organization sync reads the marketplace repository's default branch through your organization's GitHub or GitLab connection on claude.ai, whichever matches the repository's host:

* **github.com**: the Claude GitHub App, which you install when you [sync a marketplace from github.com](#sync-a-marketplace-from-github-com)
* **Your GitHub Enterprise Server host**: your organization's [GitHub Enterprise App](https://code.claude.com/docs/en/github-enterprise-server#admin-setup)
* **gitlab.com or your self-managed GitLab instance**: the access token in your organization's [GitLab configuration](#sync-a-gitlab-hosted-marketplace) for that host
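
The host-to-connection mapping above can be sketched as a small lookup, which may help you confirm which connection a repository needs before you add it. This is an illustration rather than how organization sync is implemented. The function `connection_for`, its parameters, and the example URLs on github.com are hypothetical.

```python
from urllib.parse import urlparse


# Hypothetical helper: mirrors the list of hosts above, not a real API.
def connection_for(repo_url, ghes_hosts=(), gitlab_hosts=()):
    """Return the connection that would read repo_url, or None if none matches.

    ghes_hosts: GitHub Enterprise Server hosts your organization has set up.
    gitlab_hosts: hosts that already have a GitLab configuration.
    """
    host = urlparse(repo_url).hostname
    if host == "github.com":
        return "Claude GitHub App"
    if host in ghes_hosts:
        return "GitHub Enterprise App"
    # gitlab.com needs its own configuration, just like a self-managed host.
    if host in gitlab_hosts:
        return f"GitLab configuration for {host}"
    return None


print(connection_for("https://github.com/example-org/claude-plugins"))
print(connection_for(
    "https://gitlab.example.com/platform/claude-plugins",
    gitlab_hosts={"gitlab.example.com"},
))
```

A result of `None` means the host has no matching connection yet, so you'd set one up before adding the marketplace.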

### Sync a marketplace from github.com

When you sync a marketplace from github.com, organization sync reads the repository through the Claude GitHub App. As you add the marketplace, you choose the availability its plugins start with. To sync a marketplace from a private or internal repository on github.com, follow these steps:

**1. Open Plugins & skills or Plugins**

Go to [**Plugins & skills** or **Plugins**](https://claude.ai/admin-settings/skills?tab=inventory) in **Organization settings**.

**2. Select Sync from GitHub**

* **On the Plugins & skills page**: select **Add**, then **Sync from GitHub**
* **On the Plugins page**: select **Add plugins**, then **Sync from GitHub**

**3. Connect to GitHub**

If the dialog shows **Connect to GitHub**, select it and authorize. GitHub returns you to the dialog.

**4. Choose the repository**

Search for the repository or enter it as `owner/repo`. The list shows private and internal repositories.

**5. Install the Claude GitHub App if needed**

If the repository isn't in the list, select the **Install the Claude GitHub App** link at the bottom of the list. If the list has no repositories, select the install button there instead. Grant the app access to the repository on GitHub and return to the dialog.

**6. Turn on automatic sync**

Make sure **Sync automatically** is on, so that the marketplace syncs each time someone pushes to the default branch. Claude creates the webhook on the repository for you.

**7. Choose the default access**

Choose the **Default access** for the plugins in this marketplace.

**8. Create the marketplace**

Select **Create**.

The marketplace's page opens, and **Last synced** shows **Syncing...** until the first sync finishes. If the dialog says **The Claude GitHub App is not installed on** the repository, grant the Claude GitHub App access to the repository on GitHub and try again.

To turn on automatic sync later, open the marketplace from [**Marketplaces**](https://claude.ai/admin-settings/skills?tab=marketplaces) in **Organization settings** and turn on **Sync automatically**. If the marketplace shows **No webhook yet**, select **Configure webhook**, then **Enable webhook**.

### Sync a GitLab-hosted marketplace

Before you can sync a marketplace from GitLab, you need a GitLab configuration for the host. The configuration holds the access token that organization sync uses to read the repository.

Before you add the configuration, create the access token in GitLab. A personal, group, or project access token works if it can read the marketplace project and any plugin source projects on the same host. Give it the permissions for what you want Claude to do:

* **Sync the marketplace**: the `read_api` scope on a legacy token, or **Project: Read**, **Branch: Read**, and **Repository: Read** on a fine-grained token, with at least the Reporter role for either
* **Create the webhook for automatic sync as well**: the `api` scope on a legacy token, or **Webhook: Create and Delete** added to a fine-grained token, with the Maintainer role for either

If the token can't create webhooks, you can still use automatic sync. It starts after you add the marketplace's webhook in GitLab yourself. For the steps, see [Finish the webhook in GitLab](#finish-the-webhook-in-gitlab).
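
Each capability depends on both the token's permissions and its role, so it can help to see the two checks combined. This is a minimal sketch of the requirements above. The function `token_capabilities` and the `kind` values are hypothetical, and it assumes that the `api` scope also covers reading and that roles above the listed ones qualify.

```python
# GitLab's numeric access levels for these two roles.
REPORTER, MAINTAINER = 20, 40

SYNC_PERMISSIONS = {"Project: Read", "Branch: Read", "Repository: Read"}
WEBHOOK_PERMISSIONS = SYNC_PERMISSIONS | {"Webhook: Create and Delete"}


# Hypothetical helper: encodes the token requirements listed above.
def token_capabilities(kind, grants, access_level):
    """Report whether a token can sync the marketplace and create the webhook."""
    grants = set(grants)
    if kind == "legacy":
        # Assumption: the api scope includes the read access read_api grants.
        can_read = bool(grants & {"read_api", "api"})
        can_hook = "api" in grants
    elif kind == "fine-grained":
        can_read = SYNC_PERMISSIONS <= grants
        can_hook = WEBHOOK_PERMISSIONS <= grants
    else:
        raise ValueError(f"unknown token kind: {kind}")
    # Assumption: any role at or above the listed one qualifies.
    return {
        "sync": can_read and access_level >= REPORTER,
        "create_webhook": can_hook and access_level >= MAINTAINER,
    }


print(token_capabilities("legacy", ["read_api"], MAINTAINER))
# {'sync': True, 'create_webhook': False}
```

In the example, the Maintainer role isn't enough on its own: without the `api` scope, you add the webhook in GitLab yourself.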

To sync a marketplace from gitlab.com or a self-managed GitLab instance, follow these steps:

**1. Add a GitLab configuration**

As an [Owner](https://code.claude.com/docs/en/server-managed-settings#access-control), add a GitLab configuration for that host at [**Organization settings > Git providers**](https://claude.ai/admin-settings/source-control#gitlab). GitLab configurations are in public beta and apply only to plugin marketplace sync.

**2. Sync from GitLab**

Go to [**Plugins & skills** or **Plugins**](https://claude.ai/admin-settings/skills?tab=inventory) in **Organization settings**, then:

* **On the Plugins & skills page**: select **Add**, then **Sync from GitLab**
* **On the Plugins page**: select **Add plugins**, then **Sync from GitLab**

When you add the marketplace, enter the project's HTTPS URL, such as `https://gitlab.example.com/platform/claude-plugins`.

Organization sync reads the project's default branch. If you turn on **Sync automatically**, only pushes to the default branch start a sync.
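
To illustrate which pushes count, the following sketch applies the default-branch rule to a GitLab webhook payload. The `object_kind`, `ref`, and `project.default_branch` fields come from GitLab's push event format. The function `starts_sync` is hypothetical and isn't how organization sync is necessarily implemented.

```python
# Hypothetical helper: applies the default-branch rule to a webhook payload.
def starts_sync(event):
    """Return True only for a branch push to the project's default branch."""
    # Tag pushes arrive with object_kind "tag_push", so they're skipped here.
    if event.get("object_kind") != "push":
        return False
    default_branch = event["project"]["default_branch"]
    return event["ref"] == f"refs/heads/{default_branch}"


# Trimmed example payloads with only the fields the check reads.
project = {"default_branch": "main"}
to_main = {"object_kind": "push", "ref": "refs/heads/main", "project": project}
to_feature = {"object_kind": "push", "ref": "refs/heads/new-plugin", "project": project}

print(starts_sync(to_main))     # True
print(starts_sync(to_feature))  # False
```

Work on a feature branch therefore reaches members only after it lands on the default branch.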

#### Finish the webhook in GitLab

If the access token can't create the webhook, Claude shows **Finish webhook setup in GitLab** with a webhook URL and a token to add in your GitLab project under **Settings > Webhooks**.

> [!NOTE]
>
> Claude shows the token once. Copy it into GitLab before you close the dialog.

The dialog names the GitLab field the token goes in:

* **Secret token**: paste the token into **Secret token** in GitLab
* **Signing token**: select **Generate signing token** in GitLab, then replace the generated value with the token from Claude

Turn on **Push events** for the webhook and save it. The marketplace then syncs when someone pushes to the default branch.
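
If you'd rather script this step than use the GitLab UI, a minimal sketch with GitLab's project webhooks API follows. It covers only the **Secret token** case and assumes you have a separate GitLab token that's allowed to create webhooks on the project. The function `add_webhook_request` and the placeholder values are hypothetical.

```python
import json
from urllib.parse import quote
from urllib.request import Request


# Hypothetical helper: builds the request but doesn't send it.
def add_webhook_request(gitlab_url, project_path, api_token, hook_url, secret_token):
    """Build a POST that adds a push webhook to a GitLab project."""
    # GitLab accepts the URL-encoded project path in place of a numeric ID.
    project_id = quote(project_path, safe="")
    body = {"url": hook_url, "token": secret_token, "push_events": True}
    return Request(
        f"{gitlab_url}/api/v4/projects/{project_id}/hooks",
        data=json.dumps(body).encode("utf-8"),
        headers={"PRIVATE-TOKEN": api_token, "Content-Type": "application/json"},
        method="POST",
    )


# Placeholder values: copy the real URL and token from the Claude dialog.
request = add_webhook_request(
    "https://gitlab.example.com",
    "platform/claude-plugins",
    "YOUR_GITLAB_TOKEN",
    "WEBHOOK_URL_FROM_DIALOG",
    "TOKEN_FROM_DIALOG",
)
print(request.full_url)
```

To send the request, pass it to `urllib.request.urlopen`. Read both tokens from your secret store rather than committing them.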

If you lose the token, replace the webhook to get a new token. The old token then stops working. To replace the webhook, follow these steps:

**1. Open the webhook settings**

Open the marketplace from [**Marketplaces**](https://claude.ai/admin-settings/skills?tab=marketplaces) in **Organization settings** and select **Configure webhook** beside **Sync automatically**.

**2. Remove the webhook**

Select **Remove webhook**. The dialog closes.

**3. Turn the webhook on again**

Select **Configure webhook** again, then **Enable webhook**. The dialog shows a new token.

**4. Replace the webhook in GitLab**

In your GitLab project, go to **Settings > Webhooks**, delete the old webhook, and add a new one with the URL and token from the dialog.
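
The GitLab side of the replacement can be sketched as two calls to GitLab's project webhooks API: delete the old webhook, then add the new one. This assumes the **Secret token** case, a GitLab token that's allowed to manage webhooks, and that you already looked up the old webhook's ID. The function `replacement_requests` and the example values are hypothetical.

```python
import json
from urllib.parse import quote
from urllib.request import Request


# Hypothetical helper: returns the requests in the order to send them.
def replacement_requests(gitlab_url, project_path, api_token,
                         old_hook_id, new_url, new_secret):
    """Build a DELETE for the old webhook and a POST for its replacement."""
    hooks_url = f"{gitlab_url}/api/v4/projects/{quote(project_path, safe='')}/hooks"
    auth = {"PRIVATE-TOKEN": api_token}
    delete_old = Request(f"{hooks_url}/{old_hook_id}", headers=auth, method="DELETE")
    add_new = Request(
        hooks_url,
        data=json.dumps(
            {"url": new_url, "token": new_secret, "push_events": True}
        ).encode("utf-8"),
        headers={**auth, "Content-Type": "application/json"},
        method="POST",
    )
    return [delete_old, add_new]


# Placeholder values, including the hypothetical webhook ID 42.
requests_to_send = replacement_requests(
    "https://gitlab.example.com", "platform/claude-plugins", "YOUR_GITLAB_TOKEN",
    42, "WEBHOOK_URL_FROM_DIALOG", "NEW_TOKEN_FROM_DIALOG",
)
for item in requests_to_send:
    print(item.get_method(), item.full_url)
```

A `GET` request to the same `hooks` URL lists the project's webhooks with their IDs.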

## Plugin sources that organization sync accepts

The repository you sync is a [plugin marketplace](https://code.claude.com/docs/en/plugins/create-marketplace): it has a `.claude-plugin/marketplace.json` file that lists your plugins and the location of each one. On a [Team or Enterprise plan](https://claude.com/pricing), organization sync applies these rules to the marketplace repository and to each plugin source the marketplace lists:

* **Marketplace repository**: on github.com and gitlab.com, the marketplace repository must be private or internal
* **Plugin source types**: each plugin source must be of type `github`, `url`, or `git-subdir`, or a [relative path](https://code.claude.com/docs/en/plugins/marketplace-reference#relative-path-plugin-source) that starts with `./`. If you list a plugin by bare name under `metadata.pluginRoot`, organization sync rejects it as an unsupported source. Write the path out instead, such as `./plugins/deploy-tools`
* **Private plugin sources**: a plugin source can be private when it's one of the following:
  * A github.com source that shares the marketplace repository's owner. If that owner is a personal GitHub account and you add the marketplace on or after December 10, 2026, the source must also be in the marketplace repository itself
  * A source on your organization's GitHub Enterprise host with the GitHub Enterprise App installed on the repository
  * A `url` or `git-subdir` source on the same GitLab host as the marketplace repository. On gitlab.com, the source must also be under the same top-level group or user namespace as the marketplace repository
* **Public plugin sources**: any other plugin source must be a public repository on github.com, gitlab.com, or bitbucket.org, which organization sync fetches without credentials. Organization sync rejects plugin sources on hosts these rules don't cover
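
The source rules above can be sketched as a pre-check you run on each `source` value before you sync. The function `check_source` and its result labels are hypothetical. It assumes that a `github` source names its repository in a `repo` field and that `url` and `git-subdir` sources use an HTTPS `url` field. It doesn't model the personal-account rule or verify that the GitHub Enterprise App is installed.

```python
from urllib.parse import urlparse

REMOTE_TYPES = {"github", "url", "git-subdir"}
PUBLIC_HOSTS = {"github.com", "gitlab.com", "bitbucket.org"}


def host_and_owner(url):
    """Return the host and the first path segment (owner or top-level group)."""
    parsed = urlparse(url)
    return parsed.hostname, parsed.path.strip("/").split("/")[0].lower()


# Hypothetical helper: an approximation of the rules, not the sync's own check.
def check_source(source, marketplace_url, ghes_hosts=(), self_managed_gitlab=()):
    """Return "in-repo", "private-ok", "public-only", or "rejected"."""
    if isinstance(source, str):
        # A bare name, as used with metadata.pluginRoot, lacks the "./" prefix.
        return "in-repo" if source.startswith("./") else "rejected"

    kind = source.get("source")
    if kind not in REMOTE_TYPES:
        return "rejected"

    # Assumption: the field names "repo" and "url".
    if kind == "github":
        url = f"https://github.com/{source['repo']}"
    else:
        url = source["url"]
    host, owner = host_and_owner(url)
    market_host, market_owner = host_and_owner(marketplace_url)

    # github.com and gitlab.com require the same owner or top-level namespace.
    if host == market_host and host in {"github.com", "gitlab.com"}:
        if owner == market_owner:
            return "private-ok"
    # The GitHub Enterprise App must also be installed, which isn't checked here.
    if host in ghes_hosts:
        return "private-ok"
    # A self-managed GitLab source only needs to share the marketplace's host.
    if host == market_host and host in self_managed_gitlab:
        return "private-ok"

    return "public-only" if host in PUBLIC_HOSTS else "rejected"


# Hypothetical marketplace and plugin repositories.
marketplace = "https://github.com/example-org/claude-plugins"
print(check_source("./plugins/deploy-tools", marketplace))  # in-repo
print(check_source("deploy-tools", marketplace))  # rejected
print(check_source({"source": "github", "repo": "other-org/tools"}, marketplace))  # public-only
```

A `public-only` result means the source works only if its repository is public, because organization sync fetches it without credentials.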

To include private plugins without relying on the private source rules, place the plugin folders inside the marketplace repository and reference them with a relative path. Organization sync packages each plugin during distribution, so members never need access to a separate source repository. For example, this `marketplace.json` plugin entry references a plugin you committed at `plugins/deploy-tools` in the marketplace repository:

```json
{
  "name": "deploy-tools",
  "source": "./plugins/deploy-tools"
}
```
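
If every plugin lives in its own folder under `plugins/`, you can generate these entries instead of writing them by hand. This is a minimal sketch: `write_marketplace` and the example names are hypothetical, and it assumes the file's top-level fields are `name`, `owner`, and `plugins`, so confirm them against the marketplace reference.

```python
import json
import tempfile
from pathlib import Path


# Hypothetical helper: overwrites any existing marketplace.json.
def write_marketplace(repo_root, name, owner):
    """List each folder under plugins/ with a full "./" relative path."""
    root = Path(repo_root)
    plugins = [
        {"name": folder.name, "source": f"./plugins/{folder.name}"}
        for folder in sorted((root / "plugins").iterdir())
        if folder.is_dir()
    ]
    # Assumption: the top-level fields "name", "owner", and "plugins".
    manifest = {"name": name, "owner": {"name": owner}, "plugins": plugins}
    target = root / ".claude-plugin" / "marketplace.json"
    target.parent.mkdir(exist_ok=True)
    target.write_text(json.dumps(manifest, indent=2) + "\n", encoding="utf-8")
    return manifest


# Try it on a throwaway repository with one plugin folder.
with tempfile.TemporaryDirectory() as repo:
    (Path(repo) / "plugins" / "deploy-tools").mkdir(parents=True)
    manifest = write_marketplace(repo, "example-plugins", "Example Org")
    print(manifest["plugins"])
```

Writing out the full `./plugins/` path in every entry avoids the bare names that organization sync rejects.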

### Keep executables out of the top-level bin directory

Don't include a top-level `bin/` directory in any plugin you distribute through organization settings. By default, claude.ai rejects a plugin that has one, whether the plugin arrives by marketplace sync or by direct upload to [**Plugins & skills** or **Plugins**](https://claude.ai/admin-settings/skills?tab=inventory) in **Organization settings**. The error message starts with `Plugin contains a top-level bin/ directory`. During a marketplace sync, organization sync rejects that plugin and syncs the rest of the marketplace.
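
Because the rest of the marketplace still syncs, a rejected plugin can be easy to miss. The following sketch finds affected plugins before you push. The function `plugins_with_top_level_bin` and the plugin name `lint-tools` are hypothetical, and it checks only plugins with relative path sources, assuming entries are listed under a `plugins` key.

```python
import json
import tempfile
from pathlib import Path


# Hypothetical helper: inspects only plugins stored in the marketplace repository.
def plugins_with_top_level_bin(repo_root):
    """Return the names of in-repository plugins that have a top-level bin/."""
    root = Path(repo_root)
    manifest_path = root / ".claude-plugin" / "marketplace.json"
    manifest = json.loads(manifest_path.read_text(encoding="utf-8"))
    # Assumption: entries are listed under "plugins".
    return [
        entry["name"]
        for entry in manifest["plugins"]
        if isinstance(entry["source"], str)
        and (root / entry["source"] / "bin").is_dir()
    ]


# Try it on a throwaway repository where only one plugin has bin/.
with tempfile.TemporaryDirectory() as repo:
    base = Path(repo)
    (base / "plugins" / "deploy-tools" / "bin").mkdir(parents=True)
    (base / "plugins" / "lint-tools" / "scripts").mkdir(parents=True)
    (base / ".claude-plugin").mkdir()
    entries = [
        {"name": name, "source": f"./plugins/{name}"}
        for name in ("deploy-tools", "lint-tools")
    ]
    (base / ".claude-plugin" / "marketplace.json").write_text(
        json.dumps({"plugins": entries}), encoding="utf-8"
    )
    offenders = plugins_with_top_level_bin(repo)
    print(offenders)  # ['deploy-tools']
```

You could run a check like this in CI and fail the build when the list isn't empty.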

Keep executables in another directory, such as `scripts/`, and reference them as `${CLAUDE_PLUGIN_ROOT}/scripts/<name>` from your [skills, hooks, or MCP server configs](https://code.claude.com/docs/en/plugins/manifest-reference#environment-variables).
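
For a plugin that already has a `bin/` directory, the move can be sketched as a rename plus a rewrite of the path references. The function `move_bin_to_scripts`, the script name `deploy.sh`, and the file `sample.json` are hypothetical. It assumes the references live in `.json` and `.md` files and use the `${CLAUDE_PLUGIN_ROOT}/bin/` prefix.

```python
import json
import tempfile
from pathlib import Path

OLD_PREFIX = "${CLAUDE_PLUGIN_ROOT}/bin/"
NEW_PREFIX = "${CLAUDE_PLUGIN_ROOT}/scripts/"


# Hypothetical helper: edits files in place, so run it on a clean Git checkout.
def move_bin_to_scripts(plugin_root):
    """Rename bin/ to scripts/ and return the files whose references changed."""
    root = Path(plugin_root)
    scripts = root / "scripts"
    if scripts.exists():
        raise FileExistsError("scripts/ already exists, merge it by hand")
    (root / "bin").rename(scripts)

    changed = []
    for path in sorted(root.rglob("*")):
        # Assumption: references appear only in JSON configs and Markdown files.
        if path.is_file() and path.suffix in {".json", ".md"}:
            text = path.read_text(encoding="utf-8")
            if OLD_PREFIX in text:
                path.write_text(text.replace(OLD_PREFIX, NEW_PREFIX), encoding="utf-8")
                changed.append(path.relative_to(root).as_posix())
    return changed


# Try it on a throwaway plugin with one script and one sample JSON file.
with tempfile.TemporaryDirectory() as plugin:
    base = Path(plugin)
    (base / "bin").mkdir()
    (base / "bin" / "deploy.sh").write_text("#!/bin/sh\n", encoding="utf-8")
    config = base / "sample.json"
    config.write_text(json.dumps({"command": OLD_PREFIX + "deploy.sh"}), encoding="utf-8")

    changed = move_bin_to_scripts(plugin)
    command = json.loads(config.read_text(encoding="utf-8"))["command"]
    print(changed)  # ['sample.json']
    print(command)  # ${CLAUDE_PLUGIN_ROOT}/scripts/deploy.sh
```

The sketch doesn't catch places that call an executable by its bare name, so search for those and give them the full `${CLAUDE_PLUGIN_ROOT}/scripts/` path by hand.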

## Next steps

* [Manage plugins for your organization](/docs/plugins/admin#set-availability): set each synced plugin to available, installed by default, or required
* [Roll out a plugin to your whole organization](/docs/plugins/org-rollout): reach members in claude.ai and Cowork and developers in the Claude Code command line with one plugin
* [Create a marketplace](https://code.claude.com/docs/en/plugins/create-marketplace) in the Claude Code docs: write the `marketplace.json` file that lists your plugins