# Plugins
Source: https://claude.com/docs/plugins/overview

Add plugins to Claude: what a plugin adds, where to find and install one, and where it's available across chat, Cowork, and Claude Code.

A plugin packages [skills](/docs/skills/overview), [MCP connectors](/docs/connectors/getting-started), and [commands and agents](#compare-what-each-plugin-component-adds) so you can add them to Claude as one unit. You add plugins from [**Plugins**](https://claude.ai/customize/plugins) in claude.ai or the Claude desktop app, or from **Customize > Plugins** if your sidebar shows **Customize**. Each plugin is saved to your account, so you can also use it in Cowork and Claude Code without installing it again.

This page is for people using plugins in claude.ai, the Claude desktop app, and Cowork.

> [!NOTE]
>
> * If you want to build a plugin or submit one to the directory, see [Plugin structure and testing](/docs/plugins/build) and [Publish to the directory](/docs/directory/publish)
> * If you install and manage plugins from the Claude Code command line, see [Install plugins](https://code.claude.com/docs/en/plugins/install) in the Claude Code docs
> * If you have a `.mcpb` file to install into the Claude desktop app, see [Install a local connector in the desktop app](/docs/connectors/custom/add-unlisted#install-a-local-connector-in-the-desktop-app)

To get started, [find and add a plugin](#find-and-add-a-plugin), then see [how to use it in each app](#use-a-plugin) and [where it becomes available on your account](#find-the-plugin-in-each-app).

## Install a plugin

Every way of adding a plugin to your account starts from [the plugins page](https://claude.ai/customize/plugins) in claude.ai. In the desktop app, if the sidebar shows **Plugins**, select it. If it shows **Customize**, select [**Customize**](https://claude.ai/customize), then **Plugins**. The plugins you've added are listed in [your plugins](https://claude.ai/customize/plugins/yours).

### Before you add a plugin

A plugin's skills and commands are instructions Claude follows, and its connectors reach outside services with the account you connect. Some parts of a plugin also run code:

* **Agents and hooks**: can run commands on your computer when Claude Code runs there, and in Cowork sessions on your computer. Chat skips agents and hooks, except in a conversation with the [unified Claude experience](https://support.claude.com/en/articles/16761823-claude-cowork-and-chat-are-one-claude), which combines chat and Cowork
* **A local connector**: runs a program on a machine, such as your computer or one in the cloud, rather than reaching a service over the internet. The plugin's page marks it **Runs in each session** or lists it apart from the plugin's other connectors
* **A mod**: code that runs inside Claude Code and can change what it does and shows. See [Decide whether to trust a mod](https://code.claude.com/docs/en/plugins/mods/overview#decide-whether-to-trust-a-mod)

Anthropic checks plugins listed in the directory: every version gets automated validation and a security scan, as [Prepare for review](/docs/directory/publish#prepare-for-review) describes. Those checks don't cover a plugin you add from a marketplace URL or upload yourself, so add those only from sources you trust.

On [Team and Enterprise plans](https://claude.com/pricing), an Owner controls which sources members see and whether they can add their own, as [Manage plugins for your organization](/docs/plugins/admin) covers.

### Find and add a plugin

On [the plugins page](https://claude.ai/customize/plugins), you can add a plugin that's listed there, add a marketplace of plugins with **Add > Add marketplace**, or upload a plugin with **Add > Upload plugin**:

* **A plugin listed on the page**: the plugins available to you come from Anthropic's default marketplaces, the directory, and any sources your organization provides. Select one to read what it contains, then select **Add**. The directory's plugins appear on Free, Pro, Max, Ultra, Team, and Enterprise plans. On Team and Enterprise plans, an Owner chooses which Anthropic sources the organization includes, so you see the directory only if your organization keeps it
* **Add > Add marketplace**: add a [plugin marketplace](https://code.claude.com/docs/en/plugins/create-marketplace), a Git repository that contains plugins, so its plugins appear alongside the others. Enter a repository URL such as `https://github.com/your-org/your-plugins` or the `owner/repo` shorthand for GitHub
  * For a marketplace you add yourself, GitHub and GitHub Enterprise repositories work, and so do public GitLab and Bitbucket repositories
  * To add a private GitHub repository, connect your GitHub account when the dialog asks and give the Claude GitHub App access to the repository. If access is missing, the dialog says so and shows **Connect GitHub** or **Install the Claude GitHub App**
  * Plugins your organization distributes from its own repositories come through [organization settings](/docs/plugins/admin#add-your-own-plugins) instead
* **Add > Upload plugin**: upload a plugin from your computer as a `.zip` or `.plugin` file. If you have the plugin as a folder, zip either the folder itself or its contents; both work as long as the archive holds one `.claude-plugin/plugin.json`
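
The two ways of entering a marketplace can point at the same repository. This minimal sketch shows how the `owner/repo` shorthand relates to a full URL, assuming the shorthand expands to `https://github.com/owner/repo`. The `marketplace_url` helper is hypothetical and isn't how the dialog itself parses your input.

```python
def marketplace_url(source: str) -> str:
    """Hypothetical helper: return a full repository URL for a marketplace entry."""
    if source.startswith("https://"):
        # A full URL, on any supported host, is returned unchanged.
        return source
    owner, _, repo = source.partition("/")
    if not owner or not repo or "/" in repo:
        raise ValueError(f"expected a URL or owner/repo, got {source!r}")
    # Assumption: the shorthand refers to a repository on github.com.
    return f"https://github.com/{owner}/{repo}"


print(marketplace_url("your-org/your-plugins"))
# https://github.com/your-org/your-plugins
```

Because the shorthand is for GitHub, enter the full URL for a GitLab or Bitbucket repository.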

[Plugin feature support across platforms](/docs/plugins/platform-support#compare-installation-sync-and-admin-controls) lists the size and count limits.
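
If you want to check an archive before you upload it, this minimal sketch zips a plugin folder both ways and counts the `.claude-plugin/plugin.json` files inside. The `my-plugin` folder, the manifest's contents, and both helper functions are hypothetical, and the check doesn't cover the size and count limits.

```python
import json
import tempfile
import zipfile
from pathlib import Path

MANIFEST = ".claude-plugin/plugin.json"


def zip_plugin(folder: Path, archive: Path, keep_folder: bool) -> None:
    """Hypothetical helper: zip the folder itself, or only its contents."""
    base = folder.parent if keep_folder else folder
    with zipfile.ZipFile(archive, "w", zipfile.ZIP_DEFLATED) as zf:
        # rglob("*") also walks dot-directories such as .claude-plugin.
        for path in sorted(folder.rglob("*")):
            if path.is_file():
                zf.write(path, path.relative_to(base).as_posix())


def count_manifests(archive: Path) -> int:
    """Hypothetical helper: count manifests at the archive root or in a subfolder."""
    with zipfile.ZipFile(archive) as zf:
        return sum(
            name == MANIFEST or name.endswith("/" + MANIFEST)
            for name in zf.namelist()
        )


counts = {}
with tempfile.TemporaryDirectory() as tmp:
    plugin = Path(tmp) / "my-plugin"  # hypothetical plugin folder
    (plugin / ".claude-plugin").mkdir(parents=True)
    # Placeholder manifest contents, not a complete manifest.
    (plugin / MANIFEST).write_text(json.dumps({"name": "my-plugin"}))
    for label, keep_folder in (("folder", True), ("contents", False)):
        archive = Path(tmp) / f"{label}.zip"  # written outside the plugin folder
        zip_plugin(plugin, archive, keep_folder)
        counts[label] = count_manifests(archive)

print(counts)  # {'folder': 1, 'contents': 1}
```

A count of 0 can mean your zip tool skipped the `.claude-plugin` directory because its name starts with a dot. A count above 1 can mean the archive holds more than one plugin.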

### Upload a plugin file

If you have a plugin as a file, such as one that someone sent you, you can upload it. Choose only plugins from [sources you trust](#before-you-add-a-plugin), then follow these steps:

1. Open [the plugins page](https://claude.ai/customize/plugins). You can also get there in one of these ways, depending on what you see in Claude:
   * Select **Plugins** in the sidebar.
   * Go to **Settings > Plugins**, scroll to the bottom, and select **Find and add more plugins**. If you have no plugins yet, select the **Plugins** link there instead.
   * If your sidebar shows **Customize**, select it, then **Plugins**.
2. Select **Add** (or **New**), then **Upload plugin**. On Team and Enterprise plans, if the menu doesn't show **Upload plugin**, ask an Owner whether members can add their own plugins.
3. Choose your `.zip` or `.plugin` file, then select **Upload**. The plugin then appears in your list of plugins.

### Find the plugin in each app

After you install a plugin, it's recorded on your account for the organization you're in, and you can use its components wherever you use that account:

* **Chat on the web, desktop, and mobile**: its skills, commands, and connectors are available in your conversations
* **Cowork**: its skills, commands, agents, and connectors load into your tasks the next time you start one
* **Claude Code**: it downloads as a synced plugin the next time you start a session signed in to the same account. Run `/reload-plugins` in that session to load it, or start Claude Code again. Plugins you install from the Claude Code command line aren't added to your claude.ai account

### Bundled connectors

On Free, Pro, Max, and Ultra plans, Claude may connect a plugin's connector when you add the plugin, or ask you to sign in to it. On Team and Enterprise plans, an Owner adds a plugin's connectors for the organization. To see the connectors a plugin includes, open the plugin from [your plugins](https://claude.ai/customize/plugins/yours) and look under **Connectors**. A connector can show states such as these:

* **Connected**: the connector is already connected on your account, so there's nothing more to do
* **Not connected** or **Not added**: you haven't connected the connector, or it isn't on your account yet. Add or connect it from the plugin's page. On Team and Enterprise plans, an Owner adds the connector for the organization. If you can't add it yourself, ask an Owner to add it, then connect it with your own account

The plugin's skills load whether or not you connect anything. A skill that uses a connector's service can't reach that service until the connector shows **Connected**. To disconnect one and keep the plugin, see [Manage installed plugins](#manage-installed-plugins).
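
The connector states and what to do about each one can be sketched as a short decision. The state labels come from the plugin's page; the `next_step` function and its `can_add` parameter are hypothetical names for this illustration only.

```python
from enum import Enum


class ConnectorState(Enum):
    CONNECTED = "Connected"
    NOT_CONNECTED = "Not connected"
    NOT_ADDED = "Not added"


def next_step(state: ConnectorState, can_add: bool) -> str:
    """Hypothetical helper: what to do so a skill can reach the connector's service."""
    if state is ConnectorState.CONNECTED:
        return "nothing more to do"
    if state is ConnectorState.NOT_ADDED and not can_add:
        # Team and Enterprise members who can't add the connector themselves.
        return "ask an Owner to add it, then connect it with your own account"
    return "add or connect it from the plugin's page"


print(next_step(ConnectorState.NOT_ADDED, can_add=False))
# ask an Owner to add it, then connect it with your own account
```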

The service a connector reaches is run by its provider, which may require its own account or paid plan.

A bundled local connector runs a program on a machine, such as your computer or one in the cloud, rather than reaching a service over the internet. It works in Claude Code and in a Cowork session that runs on your computer in the desktop app, not in chat. On the plugin's page, it's marked **Runs in each session** or listed apart from the plugin's other connectors.

### Plugins your organization installs or requires

On Team and Enterprise plans, your organization can install a plugin for you in one of two ways:

* **Installed by default**: the plugin appears in [your plugins](https://claude.ai/customize/plugins/yours) without you having to add it, and you can turn it off
* **Required**: the plugin is installed and always on, and you can't turn it off or remove it

[Manage plugins for your organization](/docs/plugins/admin) covers those controls.

## Use a plugin

After you add a plugin, you use its skills and commands from the message box. To see the skills, commands, connectors, and agents a plugin contains, open it from [your plugins](https://claude.ai/customize/plugins/yours). Its page lists them by kind.

You can run a plugin's skill or command in chat, Cowork, and Claude Code:

* **Chat in claude.ai or the desktop app**: describe the task, and Claude loads the plugin's skill when the task matches it. To pick one yourself:

  1. Type `/` in the message box. The menu lists your skills with the name of the plugin each one came from.
  2. Type the plugin's name, or `plugin-name:skill-name`, to narrow the list.
  3. Select the skill.

  A plugin's commands appear in the same menu as skills.
* **Cowork**: type `/plugin-name:command` to run a command, or describe the task and let Claude load the matching skill. Cowork also runs the plugin's agents
* **Claude Code**: type `/plugin-name:skill-name`. [Install and manage plugins](https://code.claude.com/docs/en/plugins/install) in the Claude Code docs covers the command line
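
The `plugin-name:skill-name` form is easier to see with concrete names. In this minimal sketch, the `reports` plugin, its `export` skill or command, and the helper are hypothetical.

```python
def invocation(plugin: str, name: str) -> str:
    """Hypothetical helper: the text you type in Cowork or Claude Code."""
    return f"/{plugin}:{name}"


print(invocation("reports", "export"))  # /reports:export
```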

If a skill or command uses one of the plugin's connectors, connect it first, as [Bundled connectors](#bundled-connectors) describes.

After you add a plugin, try it on a real task. If it doesn't help, remove it, as [Manage installed plugins](#manage-installed-plugins) describes.

## Compare what each plugin component adds

A plugin can contain skills, commands, MCP connectors, and agents, among other components. Chat, Cowork, and Claude Code each load the components they support and skip the others, so one plugin can do more in Cowork than in a chat conversation.

| Component | What it adds for you | Where it works |
| :- | :- | :- |
| Skills | Instructions Claude follows when a task matches, such as your team's process for a weekly report | Chat, Cowork, Claude Code |
| Commands | Named actions. In Cowork and Claude Code you run one by typing `/plugin-name:command`. In chat a command loads as a skill. | Chat, Cowork, Claude Code |
| MCP connectors | Access to an external tool or data source. You add or connect each one under **Connectors** on the plugin's page. | Chat, Cowork, Claude Code. [Local connectors](#bundled-connectors) don't work in chat. |
| Agents | Specialists Claude can delegate part of a task to | Cowork, Claude Code. Chat skips them except in a conversation with the [unified Claude experience](https://support.claude.com/en/articles/16761823-claude-cowork-and-chat-are-one-claude). |
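
The table can be read as a lookup from component to app. This minimal sketch mirrors it to show what one plugin loads in each place. The names are hypothetical, and `connectors` is assumed to mean connectors that reach a service over the internet, since local connectors don't work in chat.

```python
# Hypothetical lookup that mirrors the table: component -> apps that load it.
WORKS_IN = {
    "skills": {"chat", "cowork", "claude-code"},
    "commands": {"chat", "cowork", "claude-code"},
    "connectors": {"chat", "cowork", "claude-code"},  # assumes non-local connectors
    "agents": {"cowork", "claude-code"},
}


def loaded(components: list, app: str, unified: bool = False) -> list:
    """Hypothetical helper: keep the components the app supports and skip the rest."""

    def supported(component: str) -> bool:
        if component == "agents" and app == "chat":
            # Chat loads agents only with the unified Claude experience.
            return unified
        return app in WORKS_IN[component]

    return [component for component in components if supported(component)]


plugin = ["skills", "commands", "agents"]
print(loaded(plugin, "chat"))  # ['skills', 'commands']
print(loaded(plugin, "cowork"))  # ['skills', 'commands', 'agents']
```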

[Plugin feature support across platforms](/docs/plugins/platform-support) lists every component by app.

## Manage installed plugins

After you install a plugin, you can turn it off, remove it, disconnect its connectors, or update it from [your plugins](https://claude.ai/customize/plugins/yours). You can also open that list from **Settings > Plugins**, or from **Customize > Plugins** if your sidebar shows **Customize**. Plugins that other people share with you are listed there too.

* **Turn off a plugin**: open the plugin and turn off its toggle. If its page has no toggle, turn the plugin off from its menu, unless you added it yourself from a marketplace or the directory. In that case, remove it instead, and [add it again](#find-and-add-a-plugin) when you want it back. To turn a plugin back on, open it and turn it on
* **Remove a plugin**: use the plugin's menu to remove it from your account:
  1. Open the plugin.
  2. Open its menu.
  3. Select **Remove**.
* **Ask Claude to change a plugin**: open the plugin and its menu, and select **Edit with Claude** if the menu shows it. A conversation opens with a prompt about changing that plugin. **Edit with Claude** doesn't appear for plugins from your organization's own marketplaces
* **Remove a marketplace**: removing a marketplace you added also uninstalls the plugins you installed from it. You can't remove a marketplace whose menu says **Managed by your administrator**. To remove one of the others, follow these steps:
  1. Go to [the plugins page](https://claude.ai/customize/plugins) and select **Add**, then **Manage marketplaces**.
  2. Open the menu beside the marketplace and select **Remove**.
  3. In the **Remove marketplace?** dialog, which lists any plugins that go with the marketplace, select **Remove**. To get the marketplace back, [add it again](#find-and-add-a-plugin), then add the plugins you want.
* **Disconnect a bundled connector**: find it under **Connectors** on the plugin's page and disconnect it. The plugin stays installed
* **Use a plugin someone shared with you**: a plugin that another member of your organization shares with you appears in your list of plugins. If it's turned off, open it and turn it on. [What the people you share with get](/docs/plugins/share#what-the-people-you-share-with-get) covers which shares stay off until you turn them on and which can arrive turned on. The plugin stays in your list for as long as that person shares it. To share one of your own, see [Share a plugin with specific people](/docs/plugins/share#share-a-plugin-with-specific-people)
* **Get updates**: plugins from a marketplace or the directory update from their source. After a new version syncs from the source, you get it on your account automatically, with nothing to accept
  * To pull the latest versions from a marketplace you added, select **Check for updates**. For a marketplace you added yourself from github.com, you can also turn on **Sync automatically**
  * Marketplaces your organization syncs have their own setting, which [Sync your organization's plugins from a repository](/docs/plugins/org-sync) covers
  * Claude Code's own marketplaces have a separate auto-update setting
  * If an update to one of the [Claude Science plugins](/docs/claude-science-in-claude/connectors-and-skills#what-each-plugin-covers) adds a website, you still get the update, but the new site may not work until it's [allowed](/docs/claude-science-in-claude/connectors-and-skills#allow-a-new-site-from-a-plugin-update)
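
How you turn a plugin off depends on how it was installed and what its page shows. This minimal sketch puts those rules in order, including the rule that a [required plugin](#plugins-your-organization-installs-or-requires) stays on. The function and its parameters are hypothetical names for this illustration.

```python
def how_to_turn_off(required: bool, has_toggle: bool, self_added: bool) -> str:
    """Hypothetical helper.

    self_added means you added the plugin yourself from a marketplace
    or the directory.
    """
    if required:
        # A required plugin is always on and can't be turned off or removed.
        return "can't turn off"
    if has_toggle:
        return "turn off the toggle"
    if self_added:
        # With no toggle, the menu can't turn this plugin off.
        return "remove it, then add it again later"
    return "turn it off from its menu"


print(how_to_turn_off(required=False, has_toggle=False, self_added=True))
# remove it, then add it again later
```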

If a plugin you added doesn't appear where you expect it, [Install plugins in Cowork](/docs/cowork/guide/plugins) covers how the desktop app loads and updates plugins, and [Synced plugins](https://code.claude.com/docs/en/plugins/loading#synced-plugins) covers Claude Code.

## Track plugin usage in your organization

On Team and Enterprise plans, a plugin's page shows how much your organization uses it:

* **Adoption**: the number of people in your organization who used the plugin in the last 30 days. The count updates daily, and usage from older versions of Claude Code and the desktop app may not be counted
* **Activity**: the number of runs in the last 30 days
* **You**: the number of runs by you in the last 90 days. This one appears when you open the plugin from your own list
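
The three figures count different things over different windows. This minimal sketch applies the definitions to a made-up run log. The log, the `usage_figures` helper, and the exact window boundary are assumptions, not how Claude computes the numbers.

```python
from datetime import date, timedelta


def usage_figures(runs: list, me: str, today: date) -> dict:
    """Hypothetical helper: runs is a list of (person, day) pairs."""

    def within(days: int) -> list:
        # Assumption: a run counts if it's newer than `days` days ago.
        cutoff = today - timedelta(days=days)
        return [(person, day) for person, day in runs if day > cutoff]

    last_30 = within(30)
    return {
        "Adoption": len({person for person, _ in last_30}),  # distinct people
        "Activity": len(last_30),  # every run
        "You": sum(person == me for person, _ in within(90)),  # your runs only
    }


# Made-up run log for illustration.
runs = [
    ("you", date(2025, 6, 25)),
    ("teammate", date(2025, 6, 20)),
    ("teammate", date(2025, 6, 28)),
    ("you", date(2025, 5, 1)),  # outside 30 days, inside 90 days
]
figures = usage_figures(runs, me="you", today=date(2025, 6, 30))
print(figures)  # {'Adoption': 2, 'Activity': 3, 'You': 2}
```

Because **You** covers a longer window, it can include runs that **Activity** no longer counts.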

Where a plugin's page has a **Skills** tab, that tab also shows runs in the last 30 days for each skill.

Plugins you made and plugins shared with you show the organization figures differently:

* **A plugin you made**: its page shows the figures for its published copy when that copy is live in your organization
* **A plugin someone shared with you**: its page doesn't show them

[Publish a plugin to your organization](/docs/plugins/share#publish-a-plugin-to-your-organization) covers publishing.

## Create your own plugin

To make a plugin of your own, select **Add** on [the plugins page](https://claude.ai/customize/plugins), then choose one of these options:

* **Create with Claude**: start a conversation where Claude builds the plugin with you
* **Create a plugin**: open an editor and write its files directly

[Create a plugin with Claude](/docs/plugins/create-with-claude) covers both, and [Plugin structure and testing](/docs/plugins/build) covers building one as a folder for other people to install. On Team and Enterprise plans, you can then [share the plugin with specific people](/docs/plugins/share#share-a-plugin-with-specific-people) or [publish it to your organization](/docs/plugins/share#publish-a-plugin-to-your-organization).

You can also submit a plugin you build to Anthropic's directory. Once it's published, people on Free, Pro, Max, Ultra, Team, and Enterprise plans can find and add it. [Build your first plugin](/docs/plugins/quickstart) walks through building and testing an example plugin, and [Publish to the directory](/docs/directory/publish) covers who can submit and what review involves.

## Next steps

* [Plugin feature support across platforms](/docs/plugins/platform-support): check which of a plugin's components work in chat, Cowork, the desktop app, and Claude Code
* [Manage plugins for your organization](/docs/plugins/admin): make plugins available, installed by default, or required for members
* [Install plugins](https://code.claude.com/docs/en/plugins/install) in the Claude Code docs: install and manage plugins from the command line, including the ones synced from your account
* [Publish to the directory](/docs/directory/publish): submit a plugin to the directory, where Anthropic checks it before it's listed