# Plugin feature support across platforms
Source: https://claude.com/docs/plugins/platform-support

Look up which plugin components and install paths work in claude.ai chat, Cowork, and Claude Code, and why a plugin behaves differently on each.

You can install the same plugin folder everywhere you use Claude, but chat, Cowork, and Claude Code each load a different subset of what the folder can contain. Each of these surfaces usually skips the components it doesn't load, so a plugin can look complete in one place and partial in another.

This page is for anyone checking a component or behavior before relying on it, whether you're installing a plugin, building one, or submitting one to the directory.

> [!NOTE]
>
> * If you want to install and manage plugins, see [Plugins](/docs/plugins/overview)
> * If you're building a plugin, see [Plugin structure and testing](/docs/plugins/build)
> * If you run Claude Desktop on your own model provider, see its [Feature matrix](/docs/third-party/claude-desktop/feature-matrix) for feature availability
> * If you want to know where MCP Apps render, see [Add interactive UI with MCP Apps](/docs/connectors/building/mcp-apps/getting-started)

## Compare component support by app

The tables on this page use these column names:

* **Chat**: conversations in claude.ai on the web, in the Claude desktop app, and in the mobile apps
* **Cowork**: Cowork tasks in the desktop app
* **Claude Code**: the terminal, the IDE extensions, and the desktop app's Code tab

A surface skips a component marked "Ignored". A surface refuses the whole plugin if it contains a component marked "Can't be installed".
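
The two labels act at different scopes: one drops a single component, and the other rejects the plugin. The minimal sketch below models that rule for one surface. `Status` and `resolve_install` are hypothetical names used for illustration and aren't part of any Claude API.

```python
from enum import Enum
from typing import Optional


# Hypothetical model of the labels used in the component table.
class Status(Enum):
    LOADS = "Loads"
    IGNORED = "Ignored"
    BLOCKS = "Can't be installed"


def resolve_install(components: dict[str, Status]) -> Optional[list[str]]:
    """Hypothetical helper: list the components that load, or None if refused."""
    # One blocking component makes the surface refuse the whole plugin.
    if Status.BLOCKS in components.values():
        return None
    # Ignored components are dropped; the rest load.
    return [name for name, status in components.items() if status is Status.LOADS]


# Statuses for chat, taken from the component table.
chat = {"skills": Status.LOADS, "LSP servers": Status.IGNORED}
print(resolve_install(chat))                             # ['skills']
print(resolve_install({**chat, "bin/": Status.BLOCKS}))  # None
```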

| Component | Chat | Cowork | Claude Code | Notes |
| :- | :- | :- | :- | :- |
| Skills (`skills/<name>/SKILL.md`) | Loads | Loads | Loads | [Create custom skills](/docs/skills/how-to) |
| Commands (`commands/*.md`) | Loads as a skill; Claude applies it when it fits | Loads; you run it by typing `/plugin-name:command` | Loads | |
| Agents (`agents/*.md`) | Ignored, except in a conversation with the [unified Claude experience](https://support.claude.com/en/articles/16761823-claude-cowork-and-chat-are-one-claude) | Loads | Loads | |
| Hooks (`hooks/hooks.json`) | Ignored, except in a conversation with the [unified Claude experience](https://support.claude.com/en/articles/16761823-claude-cowork-and-chat-are-one-claude) | Loads | Loads | [Hooks](https://code.claude.com/docs/en/plugins/components#hooks) in the Claude Code docs |
| Remote MCP server, `http` or `sse` with a fixed URL | Listed under **Connectors** on the plugin's page; works once you add or connect it there | Loads; connect it under **Connectors** on the plugin's page | Loads | [Bundle a connector with its skill](/docs/plugins/build#bundle-an-mcp-connector-with-its-skill) |
| Local MCP server (a command the app starts), including `.mcpb` bundles | Ignored | Loads when the Cowork session runs on your computer | Loads | On the web, the plugin's page marks it **Runs in each session** or lists it apart from the plugin's other connectors |
| MCP server that references `${user_config.*}` values | Ignored when the URL contains the reference | Ignored when a referenced option has no default; Cowork doesn't prompt for values | Loads; prompts you for the values | [User configuration](https://code.claude.com/docs/en/plugins/components#user-configuration) |
| Executables in a top-level `bin/` directory | Can't be installed | Can't be installed | Loads | |
| LSP servers, output styles, themes, `settings` | Ignored | Ignored | Loads | [Plugin components](https://code.claude.com/docs/en/plugins/components) |
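
The three MCP rows overlap, because one server can be remote or local and can also reference `${user_config.*}` values. The following sketch combines those rows into one check. It takes a server entry as a JSON object with either a `command` key (local) or a `url` key (remote). The function name, its parameters, the example URL, and the option names are hypothetical. The table doesn't cover two cases, so the sketch returns "not covered" for them and marks each one in a comment.

```python
import json
import re

# Matches references such as ${user_config.region} and captures the option name.
USER_CONFIG_REF = re.compile(r"\$\{user_config\.([^}]+)\}")


def classify_mcp_server(
    server: dict, options_with_defaults: set[str], cowork_is_local: bool
) -> dict[str, str]:
    """Hypothetical helper: predict how each surface treats one MCP server."""
    # Serialize the entry so references are found in any field.
    refs = set(USER_CONFIG_REF.findall(json.dumps(server)))
    is_local = "command" in server  # "command" marks a local server.

    if is_local or USER_CONFIG_REF.search(server.get("url", "")):
        chat = "ignored"
    elif refs:
        # The table doesn't cover a reference outside the URL.
        chat = "not covered"
    else:
        chat = "connect on plugin page"

    if refs - options_with_defaults:
        cowork = "ignored"  # Cowork doesn't prompt for missing values.
    elif is_local:
        # The table doesn't cover a session that isn't on your computer.
        cowork = "loads" if cowork_is_local else "not covered"
    else:
        cowork = "connect on plugin page"

    claude_code = "loads, prompts for values" if refs else "loads"
    return {"chat": chat, "cowork": cowork, "claude_code": claude_code}


# Hypothetical remote server whose URL depends on an option with no default.
regional = {"type": "http", "url": "https://${user_config.region}.example.com/mcp"}
print(classify_mcp_server(regional, set(), cowork_is_local=True))
```

In this example, chat and Cowork both ignore the server and Claude Code prompts for `region`. Giving `region` a default changes the Cowork result but not the chat result, because chat ignores a server when its URL contains the reference.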

Before you submit a plugin to the directory, the portal shows you which surfaces it supports. A [mod](https://code.claude.com/docs/en/plugins/mods/overview) is code that a plugin names under `modules` in `hooks/hooks.json`; the directory lists mods for Claude Code.
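
To see whether a plugin folder declares a mod before you open the portal, you can inspect `hooks/hooks.json`. This minimal sketch reads the top-level `modules` key and treats any non-empty value as a declaration; it doesn't validate the entries. `declares_mod` is hypothetical.

```python
import json
import tempfile
from pathlib import Path


def declares_mod(plugin_dir: Path) -> bool:
    """Hypothetical helper: report whether hooks.json names any modules."""
    hooks_file = plugin_dir / "hooks" / "hooks.json"
    if not hooks_file.is_file():
        return False
    config = json.loads(hooks_file.read_text(encoding="utf-8"))
    # "modules" sits at the top level of the JSON object.
    return isinstance(config, dict) and bool(config.get("modules"))


with tempfile.TemporaryDirectory() as tmp:
    plugin = Path(tmp)
    print(declares_mod(plugin))  # False
    (plugin / "hooks").mkdir()
    # An array with one path, relative to hooks.json, to the hooks module.
    (plugin / "hooks" / "hooks.json").write_text(
        json.dumps({"modules": ["./register.js"]}), encoding="utf-8"
    )
    print(declares_mod(plugin))  # True
```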

## Compare installation, sync, and admin controls

Chat and Cowork read plugins from your claude.ai account, and Claude Code reads them from the machine it runs on.

| Topic | Chat and Cowork | Claude Code | Notes |
| :- | :- | :- | :- |
| Where you add plugins | [The plugins page](https://claude.ai/customize/plugins) in claude.ai or the desktop app | `/plugin` in a session, or `claude plugin install` | [Plugins](/docs/plugins/overview), [Install plugins](https://code.claude.com/docs/en/plugins/install) |
| What an install is attached to | Your account, for the organization you're in | The machine, at user, project, or local scope | |
| Which way installs travel | A plugin you install on your account also appears in Claude Code as a synced plugin at the next session start | A plugin you install from the command line isn't added to your account | [Synced plugins](https://code.claude.com/docs/en/plugins/loading#synced-plugins) |
| Hosts for a marketplace you add yourself | GitHub and GitHub Enterprise repositories, and public GitLab and Bitbucket repositories | Any Git repository, GitHub shorthand, URL, or local path | Repositories your organization syncs to distribute plugins follow [different rules](/docs/plugins/org-sync#plugin-sources-that-organization-sync-accepts) |
| Marketplace and plugin limits | Up to 25 marketplaces that you add yourself, counted per account in each organization. Each plugin can contain up to 5,000 files and 200 MB. **Upload plugin** also accepts files of up to 200 MB. | No account limits apply; installs are per machine | |
| Install from a file | **Add > Upload plugin** with a zip of the folder | `claude --plugin-dir <path>` for one session | [Plugin structure and testing](/docs/plugins/build#test-the-plugin-on-each-surface) |
| Browse the directory | [The plugins page](https://claude.ai/customize/plugins): in chat on Free, Pro, Max, Ultra, Team, and Enterprise plans, and in Cowork on paid plans. On Team and Enterprise plans, an Owner can [remove the directory as a source](/docs/plugins/admin#manage-synced-marketplaces) for the organization. | `/plugin directory`, in Claude Code v2.1.287 and later. A plugin added from the directory on claude.ai also reaches Claude Code as a synced plugin. | [Publish to the directory](/docs/directory/publish) |
| Organization controls | An Owner sets each plugin to **Not available**, **Available to install**, **Installed by default**, or **Required** | In managed settings, an admin allowlists or blocks marketplaces and force-installs plugins | [Manage plugins for your organization](/docs/plugins/admin), and the [Claude Code equivalent](https://code.claude.com/docs/en/plugins/org) |
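
Before you use **Add > Upload plugin**, you can check a folder against the file and size limits and against the `bin/` restriction for chat and Cowork. The sketch below uses 200,000,000 bytes, the stricter reading of 200 MB, and flags any file under a top-level `bin/` so that you can check whether it's an executable. `upload_problems` and `my-plugin` are hypothetical names.

```python
import tempfile
from pathlib import Path

MAX_FILES = 5_000
MAX_BYTES = 200_000_000  # The stricter reading of 200 MB.


def upload_problems(plugin_dir: Path) -> list[str]:
    """Hypothetical helper: list reasons chat or Cowork might refuse the folder."""
    files = [p for p in plugin_dir.rglob("*") if p.is_file()]
    problems = []
    if len(files) > MAX_FILES:
        problems.append(f"{len(files)} files exceeds the limit of {MAX_FILES}")
    if sum(p.stat().st_size for p in files) > MAX_BYTES:
        problems.append("contents exceed 200 MB")
    # Executables in a top-level bin/ can't be installed in chat or Cowork.
    if any(p.relative_to(plugin_dir).parts[0] == "bin" for p in files):
        problems.append("top-level bin/ contains files; check for executables")
    return problems


with tempfile.TemporaryDirectory() as tmp:
    skill_dir = Path(tmp) / "my-plugin" / "skills" / "demo"
    skill_dir.mkdir(parents=True)
    (skill_dir / "SKILL.md").write_text("# Demo\n", encoding="utf-8")
    print(upload_problems(Path(tmp) / "my-plugin"))  # []
```

Claude Code doesn't need this step for local testing, since `claude --plugin-dir <path>` loads the plugin for one session.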

## Related resources

* [Plugin structure and testing](/docs/plugins/build): lay out the plugin folder and write the manifest that all three surfaces load
* [Plugin components](https://code.claude.com/docs/en/plugins/components) in the Claude Code docs: look up every component type, including the Claude Code-only ones
* [Manage plugins for your organization](/docs/plugins/admin): as an Owner, set each plugin's availability for members