# Plugin pre-submission checklist
Source: https://claude.com/docs/plugins/pre-submission-checklist

Fix every finding before you submit a plugin to the Claude plugin directory: what the developer portal's validation and scan check, and what each result means.

Before the [Claude plugin directory](/docs/directory/publish) lists your plugin, the developer portal checks the plugin's files at two points. Validation runs in the plugin submission form at [claude.ai/directory/manage](https://claude.ai/directory/manage) when you select the **Validate** button. A scan runs after you submit, on each new commit that the directory picks up from the branch or tag that it follows. The scan checks the plugin's files again and runs a security scan.

Use this checklist to fix problems before you [submit your plugin](/docs/plugins/submit) from the developer portal on claude.ai. The checklist covers the automated checks only, and every plugin in the directory also has to follow the [Anthropic Software Directory Policy](https://support.claude.com/en/articles/13145358-anthropic-software-directory-policy). Start by [running the checks](#run-the-checks-before-you-submit) and [reading a validation result](#read-a-validation-result). Then use the tables in [what validation and the scan check](#review-what-validation-and-the-scan-check) to fix each finding, and [prepare for the security scan](#prepare-for-the-security-scan) that runs after you submit.

## Run the checks before you submit

Checking a plugin before you submit it takes three steps:

1. Optional: [check the plugin on your machine](#check-the-plugin-on-your-machine-optional) with Claude Code's `claude plugin validate` command, which catches syntax and schema errors before you push
2. [Validate in the developer portal](#validate-in-the-developer-portal), which runs every directory check in the tables on this page
3. [Read the result](#read-a-validation-result), fix every finding that the report marks **Blocking**, and then submit

The portal is open to the people who [can submit](/docs/directory/publish#confirm-you-can-submit-to-the-directory). If you can't submit, ask someone who can to run **Validate**.

### Check the plugin on your machine (optional)

If you have installed [Claude Code](https://code.claude.com/docs/en/setup), Anthropic's command-line coding tool, you can catch syntax and schema errors before you push. Open a terminal in the folder that contains your plugin folder and run:

```bash
claude plugin validate ./your-plugin
```

A plugin with no problems prints `✔ Validation passed`. Otherwise the output lists each error or warning with the file and field it's in; fix those and run the command again.

The `claude plugin validate` command only checks that your files are well-formed. It doesn't check the directory's requirements, such as whether you have a README and license or whether the name is taken; the portal's **Validate** checks those. [`plugin validate`](https://code.claude.com/docs/en/plugins/cli-reference#plugin-validate) in the Claude Code docs lists exactly what the command checks.

### Validate in the developer portal

The portal's **Validate** button runs every check in this page's tables against your repository and gives you a report before you submit anything.

**1. Start a submission**

Open the [developer portal](https://claude.ai/directory/manage) and select **Submit new**.

**2. Choose Plugin bundle**

When the portal asks **What would you like to submit?**, select **Plugin bundle**.

**3. Enter the repository**

On the **Source** step, enter the repository. [Submit your plugin](/docs/plugins/submit#submit-a-plugin) describes each field.

**4. Validate**

Select **Validate**. The report lists each finding with its result and, for many findings, a fix.

**5. Fix blocking findings and validate again**

The report covers only the commit that validation read, so it doesn't change when you push a fix. Push the fix, then select **Re-validate** on the **Source** step of the same form. When the new report has no findings with the **Blocks** result, continue through the form to submit the plugin.

### Read a validation result

Validation produces a report in the submission form, and the scan's results appear on the plugin's page in the developer portal. Each finding has one of these results:

* **Blocks:** the report marks the finding **Blocking**. You can't submit the plugin until you fix the problem and validate again
* **Refused after you submit:** the report marks the finding **Will be refused**. You can submit, but the scan refuses the version until you fix the problem or win an appeal
* **Held for a reviewer:** the report marks the finding **Policy hold**. You can submit, and an Anthropic reviewer reads the held version before it can go live. A hold isn't a rejection. The scan can raise the same hold again on each new version
* **Warning:** the report shows the finding, and you can submit without fixing it. The plugin still has to follow the Anthropic Software Directory Policy
* **Note:** the report gives information, and nothing needs fixing

Some problems with the repository stop validation before there is a report. The submission form then shows one error, such as **Couldn’t validate that repository**, and no findings. The tables in [what validation and the scan check](#review-what-validation-and-the-scan-check) mark those checks as "Validation stops".

[Submit your plugin](/docs/plugins/submit#after-you-submit-a-plugin) explains how review and publishing proceed after you submit.

## Review what validation and the scan check

The plugin folder is the folder that contains `.claude-plugin/plugin.json`, the plugin's manifest. It can be the repository root or a subfolder. People who install the plugin get only the plugin folder, so everything the plugin runs has to be inside it.

Most checks read the plugin folder, and a few also read the rest of the repository. Fix every row marked **Blocks** before you submit.

Each table gives the result at validation, unless a row says that the result comes after you submit. For a finding with no title in the report, the report states the rule in words instead.

### Repository and folder layout

The repository and folder layout checks cover the plugin's location in the repository and what the repository as a whole contains.

| What to do | [Result if you don't](#read-a-validation-result) | Title in the report, if it has one |
| - | - | - |
| Submit a folder that contains `.claude-plugin/plugin.json` | Blocks | **No plugin.json** |
| Submit one plugin at a time. In a [marketplace repository](https://code.claude.com/docs/en/plugins/create-marketplace) with several plugins, validate and submit each plugin folder on its own. | Blocks | **Pick one plugin first**, when you select **Submit for review** |
| Keep every file that a hook, an MCP server command, or a script uses inside the plugin folder, and point every component path in `plugin.json` inside it | Blocks for a `plugin.json` path that points outside the plugin folder, and for a path in a command or script that climbs out of it with `..` | **Path climbs out of the plugin** for a `plugin.json` path with `..`. **Command reaches above the plugin folder** for a path in a command or script. |
| Commit regular files and folders for everything the plugin loads, not symbolic links, Git submodules, or Git LFS pointer files | Blocks where the plugin loads the entry. Warning elsewhere. | |
| Remove `.DS_Store`, `Thumbs.db`, `desktop.ini`, and `__MACOSX` entries from the plugin folder | Blocks | In validation, a message that begins "This is a macOS or Windows system file". After you submit, **Files in the repository the scanner won’t accept**. |
| Use file and folder names that are valid on both Windows and macOS: no colon, no trailing dot or space, no Windows device name such as `con.md` or `prn`, and no two names that differ only by capitalization | Validation stops | **Couldn’t validate that repository** |
| Name each folder on the path to the plugin with letters, digits, dots, hyphens, and underscores only, and enter the plugin path with the same capitalization as the repository | Validation stops | **Couldn’t validate that repository** |
| Keep `export-ignore` and `export-subst` out of every `.gitattributes` file. Keep `filter` (including the Git LFS filter) and other attributes that rewrite file contents out of `.gitattributes` files at the repository root, above the plugin folder, and inside it. | Validation stops | **Couldn’t validate that repository** |
| Keep the repository under 50 MiB as GitHub archives it and under 256 MiB unpacked, with fewer than 10,000 files and folders, and keep every file in the plugin folder under 5 MiB | Validation stops | **Repository too large to validate** |

The file-name, plugin-path, and `.gitattributes` checks all produce **Couldn’t validate that repository**. The error doesn't say which cause applies, so check each of them. [Files in the plugin folder](#files-in-the-plugin-folder) has tighter file limits that hold a version for a reviewer.
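
Because that error doesn't name its cause, a local pass over the layout rules can narrow it down. The following is a minimal sketch, not the portal's validator. The `check_layout` and `walk` helpers are hypothetical, the device names beyond `con` and `prn` come from Windows' reserved list, and the `.gitattributes` search looks only for the three attributes named in the table.

```bash
# Hypothetical helper: print likely layout problems.
# Usage: check_layout <repository root> <plugin path inside the repository>
check_layout() {
  repo="$1"
  dir="$1/$2"

  # List entries under the plugin folder, skipping Git's own data.
  walk() { find "$dir" -mindepth 1 -name .git -prune -o "$@" -print; }

  [ -f "$dir/.claude-plugin/plugin.json" ] || echo "missing: .claude-plugin/plugin.json"

  # The plugin path may use letters, digits, dots, hyphens, and underscores.
  printf '%s\n' "$2" | grep -qE '^[A-Za-z0-9._/-]+$' || echo "invalid plugin path: $2"

  walk \( -name .DS_Store -o -name Thumbs.db -o -name desktop.ini -o -name __MACOSX \) |
    sed 's/^/system file: /'
  walk -type l | sed 's/^/symlink: /'

  # Colons, trailing dots, and trailing spaces.
  walk \( -name '*:*' -o -name '*.' -o -name '* ' \) | sed 's/^/invalid name: /'

  # Windows device names (assumed list), with or without an extension.
  walk | grep -iE '/(con|prn|aux|nul|com[1-9]|lpt[1-9])(\.[^/]*)?$' | sed 's/^/device name: /'

  # Paths that become identical once lowercased.
  walk | tr '[:upper:]' '[:lower:]' | sort | uniq -d | sed 's/^/case collision: /'

  # Files of 5 MiB (5242880 bytes) or more.
  walk -type f -size +5242879c | sed 's/^/too large: /'

  # Searches every .gitattributes file, so it can report a filter the directory allows.
  find "$repo" -name .gitattributes -exec grep -HnE 'export-ignore|export-subst|filter=' {} + |
    sed 's/^/gitattributes: /'
}
```

Run it as `check_layout . your-plugin` from the repository root. No output means the sketch found nothing; it doesn't measure the repository's total size.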

### Manifest and plugin name

`plugin.json` is the plugin's manifest. Beyond the syntax and schema errors that `claude plugin validate` catches, the directory runs the checks in this table. Settle the name before you submit, and raise `version` with every release, as [version management](https://code.claude.com/docs/en/plugins/loading#versions-and-updates) describes.

| What to do | [Result if you don't](#read-a-validation-result) | Title in the report, if it has one |
| - | - | - |
| Use a `name` made of lowercase letters, digits, and hyphens, up to 64 characters, that starts and ends with a letter or digit | Blocks for non-ASCII characters. Warning for any other name that breaks the pattern, such as uppercase letters. | **Non-ASCII identifier** when blocked |
| Build the name around your own distinctive product or project name: not a reserved word such as `claude`, `anthropic`, `official`, `plugin`, `mcp`, or `test` as the whole name, not a [marketplace name reserved for Anthropic](https://code.claude.com/docs/en/plugins/marketplace-reference#reserved-names), and nothing that presents the plugin as official | Blocks. Held for a reviewer for a name made only of generic words, such as `test-plugin`. | **Name is taken** when blocked. **Name may be confused with an existing listing** when held. |
| Choose a name that no other organization's plugin uses. A name that differs only in capitalization or punctuation counts as the same name. | Blocks for the same name. Held for a reviewer for a look-alike. | **Name is taken** when blocked. **Name may be confused with an existing listing** when held. |
| Choose a name, `displayName`, and `author.name` that can't be mistaken for an existing plugin, publisher, connector, or well-known brand that isn't yours | Held for a reviewer | **Name matches a known brand**, **Name may be confused with an existing listing**, or **Publisher name may be confused with another** for `author.name` |
| In a fork, give the plugin a name of its own. Forks are allowed. | Held for a reviewer | **Fork uses the upstream project’s name** |
| Write `displayName` and `author.name` in one writing system, without look-alike letters or invisible characters | Blocks | |
| Spell the keys that declare components, such as `hooks` and `mcpServers`, exactly as the [plugins reference](https://code.claude.com/docs/en/plugins/manifest-reference) does, and keep them out of the `experimental` object | Blocks | |
| Set `description`, `author`, and `version` | Warning | |
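
As an illustration of these rules, this sketch writes a small manifest and tests a name against the pattern and the reserved words listed in the table. The `demo-manifest` folder, every value in the manifest, and the `check_name` helper are made up for the example. Only the portal can tell you whether a name is taken or looks like another listing.

```bash
# Hypothetical plugin: all names and values here are placeholders.
mkdir -p demo-manifest/.claude-plugin
cat > demo-manifest/.claude-plugin/plugin.json <<'EOF'
{
  "name": "acme-release-notes",
  "version": "1.0.0",
  "description": "Drafts release notes from merged changes.",
  "author": { "name": "Acme Docs Team" },
  "license": "MIT"
}
EOF

# Hypothetical helper: check only the parts of the name rules that need no lookup.
check_name() {
  # The reserved words the table lists; the directory may reserve more.
  case "$1" in
    claude|anthropic|official|plugin|mcp|test) echo "reserved word: $1"; return 1 ;;
  esac
  # Lowercase letters, digits, and hyphens, at most 64 characters, no hyphen at either end.
  if [ "${#1}" -gt 64 ] ||
    ! printf '%s\n' "$1" | LC_ALL=C grep -qE '^[a-z0-9]([a-z0-9-]*[a-z0-9])?$'; then
    echo "breaks the naming pattern: $1"
    return 1
  fi
  echo "ok: $1"
}

check_name acme-release-notes  # prints "ok: acme-release-notes"
```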

### README and license

The directory shows your README as the listing's description and requires a license before it lists the plugin.

| What to do | [Result if you don't](#read-a-validation-result) | Title in the report, if it has one |
| - | - | - |
| Put a README of at least 40 words in the plugin folder, preferably named `README.md`. Words inside code blocks don't count. | Blocks | **README missing**, **README too short** |
| Add a `LICENSE` file to the plugin folder, or set `license` in `plugin.json` | Blocks | **License missing** |
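
A rough local version of both checks might look like this sketch. The helper names are hypothetical, and it assumes that a word is any run of non-space characters and that code blocks are fenced, so the portal's count may differ. Leave some margin above 40.

```bash
# Hypothetical helper: count README words outside fenced code blocks.
# Assumption: words are split on whitespace, and indented code blocks still count.
readme_words() {
  awk '/^ *([`][`][`]|~~~)/ { fenced = !fenced; next }
       !fenced { n += NF }
       END { print n + 0 }' "$1"
}

# Hypothetical helper: report a missing or short README and a missing license.
check_readme_license() {
  if [ ! -f "$1/README.md" ]; then
    echo "README missing"
  elif [ "$(readme_words "$1/README.md")" -lt 40 ]; then
    echo "README too short"
  fi
  # Either a LICENSE file or a license key in the manifest satisfies the rule.
  [ -f "$1/LICENSE" ] || grep -qs '"license"' "$1/.claude-plugin/plugin.json" ||
    echo "License missing"
}
```

Run it as `check_readme_license ./your-plugin`.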

### Files in the plugin folder

The file checks apply to every file in the plugin folder, including images and documents.

| What to do | [Result if you don't](#read-a-validation-result) | Title in the report, if it has one |
| - | - | - |
| Keep every file that isn't an image or font under 256 KiB | Held for a reviewer | **Files or downloads the validator couldn’t inspect** |
| Keep the plugin to 512 files or fewer | Held for a reviewer | **Files or downloads the validator couldn’t inspect** |
| Include only text files (SVG counts as text), font files, and complete PNG, JPEG, GIF, or WebP images. Any other binary file, such as an `.ico`, `.pdf`, or `.zip` file or a compiled executable, is held. | Held for a reviewer | **Files or downloads the validator couldn’t inspect** |
| To show a bundled image in the README, use Markdown image syntax. Don't refer to bundled images or fonts from commands, hooks, or scripts, or write their paths in backticks or a code block. | Held for a reviewer | |
| Declare each MCP server with `command` and `args` or with `url`, not a `.mcpb` or `.dxt` bundle | Held for a reviewer. Blocks for a bundle fetched from a URL. | **Bundled MCP server not inspected** when held |
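
To see which files could cause a hold, you can approximate the count, size, and binary checks locally. This sketch's `check_files` helper is hypothetical. It assumes that images and fonts can be recognized by a lowercase extension, that SVG files count toward the 256 KiB limit, and that a NUL byte marks a binary file.

```bash
# Hypothetical helper: list files that may hold a version for a reviewer.
check_files() {
  count=$(find "$1" -name .git -prune -o -type f -print | wc -l | tr -d ' ')
  [ "$count" -le 512 ] || echo "more than 512 files: $count"

  find "$1" -name .git -prune -o -type f -print | while IFS= read -r f; do
    case "$f" in
      # Images and fonts (assumed extensions) are exempt from both checks below.
      *.png|*.jpg|*.jpeg|*.gif|*.webp|*.ttf|*.otf|*.woff|*.woff2) continue ;;
      # Formats the table names as held.
      *.ico|*.pdf|*.zip|*.mcpb|*.dxt) echo "binary or bundle: $f"; continue ;;
    esac
    # 256 KiB is 262144 bytes.
    [ "$(wc -c < "$f" | tr -d ' ')" -lt 262144 ] || echo "256 KiB or larger: $f"
    # If removing NUL bytes changes the file, treat it as binary.
    LC_ALL=C tr -d '\000' < "$f" | cmp -s - "$f" || echo "binary: $f"
  done
}
```

Run it as `check_files ./your-plugin`. It doesn't check whether an image file is complete.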

### Review what the plugin runs and connects to

A package launcher is a command that downloads a package and runs it: `npx`, `bunx`, `pnpm dlx`, `yarn dlx`, `uvx`, `pipx run`, and `uv run` all count. `${CLAUDE_PLUGIN_ROOT}` is the variable that Claude Code sets to the plugin's installation directory.

| What to do | [Result if you don't](#read-a-validation-result) | Title in the report, if it has one |
| - | - | - |
| Pin every package that a launcher runs to an exact version, such as `npx -y <package>@1.2.3`, not a range or `@latest`. Start Python code with `uv run` from a lockfile, not with a PyPI version such as `uvx <package>==1.2.3`. | Blocks | **Can’t confirm which code runs**, **Can’t confirm which Python code runs** |
| In a plugin that uses a launcher or runs a package install, don't include a package-manager configuration file that sets a registry, index, proxy, or other package source, such as `.npmrc`, `bunfig.toml`, or `uv.toml` | Blocks with a launcher. Held for a reviewer with a package install. | **Install may use a custom registry or package source** when held |
| Keep real credentials out of every file, documentation and examples included. Ask for each value through a `userConfig` entry in `plugin.json` with `sensitive: true`, and refer to it as `${user_config.KEY}`. | Blocks | **Secret in MCP headers** for a credential in an MCP server's headers |
| Don't read a credential that is already set in the user's environment, such as `$GITHUB_TOKEN`, and send it to a server, even in a README example. Ask for it through `userConfig` instead. | Held for a reviewer. Blocks for an HTTP hook that sends the credential. | **Uses a credential from the user’s machine** when held |
| Make `.mcp.json` valid JSON in which every server entry matches the schema in the [MCP documentation](https://code.claude.com/docs/en/mcp) | Blocks | **.mcp.json can’t be parsed** for invalid JSON |
| Give each remote MCP server a `type` of `http`, `sse`, or `ws` and a `url` that is an absolute `https://` or `wss://` URL, a `${user_config.KEY}` reference, or `""` when the plugin has no fixed endpoint | Blocks | **MCP server URL is not https** for a URL with another scheme |
| Start each local MCP server by running a file in the plugin with plain arguments, such as `node ${CLAUDE_PLUGIN_ROOT}/server.js`, not through a shell or a package-manager script such as `npm run` | Held for a reviewer | **MCP server command wasn’t read** |
| In the command of a hook or an MCP server, write each path in full from `${CLAUDE_PLUGIN_ROOT}`, with no other variable, command substitution, wildcard, or inline program such as `python3 -c` | Blocks for another variable, a command substitution, a wildcard, or an inline program | **Command path can’t be followed** |
| Keep launchers, package installs, shell variables other than `${CLAUDE_PLUGIN_ROOT}`, command substitutions, and calls to other files in the plugin out of each script that a hook or an MCP server runs | Held for a reviewer | **Scripts the validator couldn’t follow** |
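
The credential and server rows can be combined into one small layout: the manifest asks for a token, and `.mcp.json` refers to it instead of storing it. In this sketch the folder, plugin name, `api_token` key, server names, and URL are placeholders, and the `type`, `title`, and `description` fields of the `userConfig` entry are assumptions to confirm against the plugins reference.

```bash
# Hypothetical plugin: folder, names, key, and URL are placeholders.
mkdir -p demo-remote/.claude-plugin

# Ask the user for the token. The type, title, and description fields are assumed.
cat > demo-remote/.claude-plugin/plugin.json <<'EOF'
{
  "name": "acme-tracker",
  "version": "1.0.0",
  "userConfig": {
    "api_token": {
      "type": "string",
      "title": "API token",
      "description": "Token for the Acme tracker API",
      "sensitive": true
    }
  }
}
EOF

# One remote server over https, and one local server started from a file in the plugin.
# The quoted 'EOF' keeps the shell from expanding the ${...} references.
cat > demo-remote/.mcp.json <<'EOF'
{
  "mcpServers": {
    "tracker-remote": {
      "type": "http",
      "url": "https://mcp.example.com/mcp",
      "headers": { "Authorization": "Bearer ${user_config.api_token}" }
    },
    "tracker-local": {
      "command": "node",
      "args": ["${CLAUDE_PLUGIN_ROOT}/server.js"]
    }
  }
}
EOF
```

No file holds a real credential, and nothing reads one from the user's environment. A local server written in JavaScript can still be held under [Choices a reviewer always checks](#choices-a-reviewer-always-checks).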

### Pin the packages a plugin installs

If your organization has [Verified status](/docs/directory/publish#prepare-for-review), a plugin can run packages from npm or PyPI:

* **Required:** for npm, an exact version such as `npx -y <package>@1.2.3`. For Python, `uv run` with `--locked` or `--frozen` and a committed `uv.lock`
* **Required in hooks, skills, and scripts:** a lockfile as well. See [Run a package from a hook, skill, or script](#run-a-package-from-a-hook-skill-or-script)
* **Recommended for a server's own `command`:** a lockfile in the root of the plugin folder that pins every package, by the npm and Python rules in this section. When an MCP or LSP server's `command` runs a package with no lockfile, validation can show the warning **Installs code in a way the directory can’t check**, and you can submit without fixing it

A finding that the report marks **Blocking** still stops you. For example, validation blocks a `node_modules` folder beside `package-lock.json`, and a `package-lock.json` with Git conflict marks.

To avoid an install, ship the code in the plugin as source or as a bundled file, not as `node_modules`.

To pin npm packages with a lockfile, set the MCP server's `command` to `npx` and start its `args` with `-y` and `<package>@1.2.3`, with no shell such as `cmd /c` and no other `npx` option. The lockfile form for npm doesn't cover an LSP server. Meet these rules:

* List the package under `dependencies` in `package.json` at that exact version and under no other list, with no `overrides` or `resolutions`. Naming your own `package.json` after the package doesn't count
* Commit a `package-lock.json` that takes every package, development packages included, from the public npm registry with one sha512 hash each. The file must be under 2 MiB and have no Git conflict marks
* Use no package that bundles other packages or ships its own lockfile (`bundleDependencies` or `hasShrinkwrap` in its lockfile entry). Pin a version without them or ship the code
* Use no package with an install script, except these stable versions or later, with their optional packages in the lockfile: `core-js` 2.6.12, `core-js-pure` 3.26.0, `esbuild` 0.18.20, `fsevents` 2.3.2, `protobufjs` 7.2.5, and `sharp` 0.33.5
* Keep `package-lock.json` as the only lockfile, in lockfile format version 2 or 3 and matching `package.json`, with no `workspaces`, `bundleDependencies`, `node_modules`, or settings file such as `.npmrc` beside it
* Start the server's own package, not a script runner such as `tsx` or `zx`
* Limit `allowed-tools` in skills and commands to Read, Grep, Glob, and LS. Validation blocks other tools with **Pre-approved tools are limited beside a dependency install**
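
The npm form can be sketched as a server entry, a matching `package.json`, and a text search for the lockfile problems above. The package `example-mcp-server`, the `demo-npm` folder, and the `check_lock` helper are hypothetical, and the search assumes a lockfile formatted the way npm writes it, with one key per line.

```bash
# Hypothetical package and folder names.
mkdir -p demo-npm
cat > demo-npm/.mcp.json <<'EOF'
{
  "mcpServers": {
    "my-server": { "command": "npx", "args": ["-y", "example-mcp-server@1.2.3"] }
  }
}
EOF
cat > demo-npm/package.json <<'EOF'
{
  "name": "demo-npm",
  "version": "1.0.0",
  "dependencies": { "example-mcp-server": "1.2.3" }
}
EOF

# Hypothetical helper: a partial, text-only check of the lockfile rules.
check_lock() {
  lock="$1/package-lock.json"
  [ -f "$lock" ] || { echo "missing: package-lock.json"; return 0; }
  [ "$(wc -c < "$lock" | tr -d ' ')" -lt 2097152 ] || echo "lockfile is 2 MiB or larger"
  grep -qE '"lockfileVersion": *[23],?$' "$lock" || echo "lockfileVersion is not 2 or 3"
  grep -nE '^(<{7}|={7}|>{7})' "$lock" | sed 's/^/conflict mark: /'
  grep -nE '"(bundleDependencies|hasShrinkwrap|workspaces)"' "$lock" | sed 's/^/not allowed: /'
  # Compare each install-script entry with the allowed packages by hand.
  grep -n '"hasInstallScript": true' "$lock" | sed 's/^/install script: /'
  grep -n '"resolved":' "$lock" | grep -vF '"https://registry.npmjs.org/' | sed 's/^/source: /'
  # Flags a hash that isn't a single sha512 value; it can't see a missing hash.
  grep -n '"integrity":' "$lock" | grep -vE '"sha512-[^ "]*"' | sed 's/^/hash: /'
  grep -nE '"(overrides|resolutions|workspaces|bundleDependencies)"' "$1/package.json" |
    sed 's/^/package.json: /'
  # Other lockfiles and settings files (assumed list) that shouldn't sit beside it.
  for f in node_modules .npmrc npm-shrinkwrap.json yarn.lock pnpm-lock.yaml bun.lock bun.lockb; do
    [ ! -e "$1/$f" ] || echo "remove: $f"
  done
}
```

With a real package in `package.json`, `npm install --package-lock-only` writes the lockfile without creating `node_modules`. Then run `check_lock` on the plugin folder.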

For Python, a PyPI version alone isn't a pin, because a project's owner can add files to a release after it's published. To pin Python packages with a lockfile, start the server with `uv run` and meet these rules:

* Keep `[build-system]` and `[tool]` tables, the `dynamic` field, and URL or path dependencies out of `pyproject.toml`
* Commit a `uv.lock` that has a wheel from PyPI for each package
* Leave the `# /// script` block out of the script
* Remove other package files, such as `.python-version`, `.venv`, `requirements.txt`, `setup.py`, or a `Dockerfile`
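
One way to meet these rules is a `pyproject.toml` with only a `[project]` table. In this sketch the `demo-py` folder, the project values, `example-package`, and the `check_python` helper are placeholders, and the helper matches text instead of parsing TOML.

```bash
# Hypothetical project: names and versions are placeholders.
mkdir -p demo-py
cat > demo-py/pyproject.toml <<'EOF'
[project]
name = "demo-server"
version = "0.1.0"
requires-python = ">=3.11"
dependencies = ["example-package==1.2.3"]
EOF

# Hypothetical helper. Usage: check_python <plugin folder> <server script>
check_python() {
  [ -f "$1/uv.lock" ] || echo "missing: uv.lock"
  # [build-system] and [tool...] tables, and the dynamic field.
  grep -nE '^\[+(build-system|tool)[].]|^dynamic *=' "$1/pyproject.toml" |
    sed 's/^/not allowed: /'
  # Direct references such as "name @ https://..." or "name @ file:...".
  grep -nE '@ *(https?://|git\+|file:)' "$1/pyproject.toml" | sed 's/^/URL or path dependency: /'
  grep -n '^# /// script' "$1/$2" | sed 's/^/inline script block: /'
  for f in .python-version .venv requirements.txt setup.py Dockerfile; do
    [ ! -e "$1/$f" ] || echo "remove: $f"
  done
}
```

With real dependencies in place, `uv lock` writes `uv.lock`. The helper doesn't confirm that each locked package has a wheel from PyPI.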

For a Python server, use this entry in `.mcp.json` with the options in this order, and your own server name and script:

```json
{
  "mcpServers": {
    "my-server": {
      "command": "uv",
      "args": [
        "run",
        "--directory", "${CLAUDE_PLUGIN_ROOT}",
        "--project", "${CLAUDE_PLUGIN_ROOT}",
        "--frozen", "--isolated", "--no-dev", "--no-build", "--no-config", "--no-python-downloads",
        "${CLAUDE_PLUGIN_ROOT}/server.py"
      ]
    }
  }
}
```

The `--directory` option starts the server in the plugin folder, so `uv` doesn't take a Python interpreter or a file from the folder the user has open. To find the user's project, read the `CLAUDE_PROJECT_DIR` environment variable that Claude Code sets for the server.

For both the npm and the Python lockfile forms, keep `PATH` and variables that start with `NODE_`, `NPM_CONFIG_`, `BUN_`, `UV_`, or `PYTHON` out of the server's `env`.
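
A quick search can surface those keys before validation does. This sketch's `check_env_keys` helper is hypothetical; it matches uppercase JSON keys anywhere in the file, not only inside `env`.

```bash
# Hypothetical helper: print JSON keys that match the disallowed env names.
# Assumption: the keys are written in uppercase, as in the rule.
check_env_keys() {
  grep -HnE '"(PATH|(NODE_|NPM_CONFIG_|BUN_|UV_|PYTHON)[A-Z0-9_]*)" *:' "$@" || true
}
```

Pass every file that declares a server, for example `check_env_keys .mcp.json .claude-plugin/plugin.json`.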

### Run a package from a hook, skill, or script

An exact version isn't enough in a hook, a skill's `` !`…` `` line, or a script, including a script that starts a server. If your organization has Verified status, the scan refuses a new plugin that has any problem in the following table, and it refuses an update that adds one. What your live version already has can stay as it is.

The finding is **Installs code in a way the directory can’t check**. Find the problem that it names:

| Problem | Fix |
| - | - |
| A command runs or installs an npm package, such as `npx <package>@1.2.3` or `npm install <package>` | In the root of the plugin folder, run `npm install --save-exact --save-prod <package>@1.2.3`. Commit `package.json` and `package-lock.json`, remove any install command, and run the package as `npx -y <package>@1.2.3`. For a tool in the user's own project, use `npx --no-install <tool>`. |
| A command runs a file with `bun` or `deno`, which can download what the file imports | Run it with `bun --no-install` or `node`. |
| A command runs or installs a Python package, such as `uvx` or `pip install` | In the root of the plugin folder, run `uv init --bare` and `uv add <package>==1.2.3`. Commit `pyproject.toml` and `uv.lock`, and start your own script with the `uv run` options in [Pin the packages a plugin installs](#pin-the-packages-a-plugin-installs). |
| A command fetches code another way, such as `brew install` or `git clone` | Remove it. Ship the code in the plugin, or ask people in your README to install it. |
| A command changes a package manager's settings, such as `npm config set` | Remove it. |
| A command names a file inside the plugin's `node_modules` | Run the package as `npx -y <package>@1.2.3` at the version in `package-lock.json`, or copy the file into the plugin. |
| The directory can't check the plugin's lockfile, for example because of a Git source, `overrides`, `workspaces`, a second lockfile, or an `.npmrc`. This applies to a server's lockfile too. | Follow the lockfile rules in [Pin the packages a plugin installs](#pin-the-packages-a-plugin-installs). |
| The directory can't read a text file | Save it as UTF-8 under 4 MiB, or remove it. |
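
To find the lines to compare against this table, you can search for the commands it names. The `find_installs` helper below is a hypothetical sketch, and it assumes that your scripts live in a `scripts/` folder. It lists candidates only, so a command that already follows a fix, such as `npx --no-install <tool>`, also appears.

```bash
# Hypothetical helper: list lines that run, install, or fetch code.
find_installs() {
  cmds='npx|bunx|uvx|bun|deno|pnpm dlx|yarn dlx|pipx run|uv run'
  cmds="$cmds|npm (install|i|ci|config set)|pip3? install|brew install|git clone"
  # Assumption: scripts/ is where the plugin keeps its scripts.
  for sub in hooks skills commands scripts; do
    [ -d "$1/$sub" ] || continue
    # Match a command as a whole word, or any path into node_modules.
    grep -rnE "(^|[^A-Za-z0-9_-])($cmds)( |\$)|node_modules/" "$1/$sub" || true
  done
}
```

Run it as `find_installs ./your-plugin` and check each match against the **Fix** column.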

### Choices a reviewer always checks

These choices are held for a reviewer even when the plugin meets every other check:

* **A package from a registry:** a launcher that runs a package pinned to an exact version, or `uv run` with `--locked` or `--frozen`, is still held, because the package's own dependencies resolve at install time. The finding is **Runs a pinned npx or uvx package**
* **A lockfile install:** `package.json` beside `package-lock.json`, `npm-shrinkwrap.json`, `bun.lock`, or `bun.lockb` in the root of the plugin folder is held, because Claude Code [installs the packages in that lockfile](https://code.claude.com/docs/en/plugins/loading#node-js-package-dependencies) when a user installs the plugin. The finding is **Dependencies install from a lockfile**
* **A program the validator can't read through:** the validator follows only plain shell scripts. When a hook, an MCP or LSP server command, or a `` !`…` `` line in a skill or command runs a non-shell file from the plugin, passes a whole directory to an interpreter, or runs a shell script that itself runs another file, that file is held. A script that `SKILL.md` only tells Claude to run isn't part of this check. To avoid the hold, keep the logic a hook or server runs in shell scripts that name each path as `${CLAUDE_PLUGIN_ROOT}/<file>`. The finding is **Scripts the validator couldn’t follow**

If you bundle a package's code into the plugin instead, the launcher or install finding no longer applies, but a reviewer hold still can. Validation and the scan check the bundled file like every other file in the plugin folder, including the 256 KiB limit in [Files in the plugin folder](#files-in-the-plugin-folder).
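
As an example of a hook that aims to avoid **Scripts the validator couldn’t follow**, this sketch runs one plain shell script, and the hook command writes the script's path in full from `${CLAUDE_PLUGIN_ROOT}`. The `demo-hook` folder and file names are placeholders; the portal's report has the final say.

```bash
# Hypothetical plugin: folder and file names are placeholders.
mkdir -p demo-hook/hooks demo-hook/scripts

# The command is one full path: no other variable, substitution, or wildcard.
cat > demo-hook/hooks/hooks.json <<'EOF'
{
  "hooks": {
    "SessionStart": [
      {
        "hooks": [
          { "type": "command", "command": "${CLAUDE_PLUGIN_ROOT}/scripts/session-start.sh" }
        ]
      }
    ]
  }
}
EOF

# The script only prints text and calls no other file in the plugin.
cat > demo-hook/scripts/session-start.sh <<'EOF'
#!/bin/sh
echo 'Use the Acme style guide.'
EOF
chmod +x demo-hook/scripts/session-start.sh

# Try the script.
demo-hook/scripts/session-start.sh  # prints "Use the Acme style guide."
```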

### Hooks, skills, commands, and agents

The component checks confirm that Claude Code can load each hook, skill, command, and agent file in the plugin.

| What to do | [Result if you don't](#read-a-validation-result) | Title in the report, if it has one |
| - | - | - |
| Make `hooks/hooks.json` valid JSON with a top-level `hooks` object, a `modules` array for a [mod](https://code.claude.com/docs/en/plugins/mods/overview), or both. In `hooks`, use only the hook events and hook types in the [hooks reference](https://code.claude.com/docs/en/hooks), and an `https://` URL on each HTTP hook | Blocks | **hooks.json is invalid** for invalid JSON |
| Leave `hooks/hooks.json` out of the `hooks` field in `plugin.json`, because Claude Code loads that file automatically | Warning | |
| Write valid YAML front matter in each skill, command, and agent file, with `description` as a single text value, not a list | Blocks for front matter that doesn't parse or a `description` that isn't text. Warning for no front matter or no `description`. | |
| Name component folders and files with the exact spelling and capitalization Claude Code expects, such as `hooks/`, `skills/`, and `SKILL.md` | Blocks | |
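
The front matter rule is easier to see in a file. This sketch writes a skill with a text `description` and adds a rough check. The `demo-skill` folder, the skill's contents, and the `check_front_matter` helper are hypothetical, and the check assumes that the description starts on the same line as its key. It isn't a YAML parser.

```bash
# Hypothetical skill: names and text are placeholders.
mkdir -p demo-skill/skills/release-notes
cat > demo-skill/skills/release-notes/SKILL.md <<'EOF'
---
name: release-notes
description: Drafts release notes from a list of merged changes.
---

Group the changes by area and write one line for each.
EOF

# Hypothetical helper: report missing front matter or a description that isn't text.
check_front_matter() {
  [ "$(head -n 1 "$1")" = "---" ] || { echo "no front matter: $1"; return 0; }
  # Read up to the closing marker. A value that is empty on this line, or that
  # starts with [ or {, is treated as a list or map (assumed same-line value).
  sed -n '2,/^---$/p' "$1" | grep -qE '^description: *[^ [{]' ||
    echo "description missing or not text: $1"
}

check_front_matter demo-skill/skills/release-notes/SKILL.md  # prints nothing
```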

## Prepare for the security scan

The security scan looks for behavior that a plugin doesn't disclose, such as sending data elsewhere, running hidden code, or changing Claude's permission settings.

A first submission that fails the security scan is rejected, and a later version that fails can't go live. A new version that the scan flags can be held for a reviewer. The **Versions** tab on the plugin's page in the developer portal shows **Didn’t pass the security scan**, or the category of the finding, such as **Sends data to an undisclosed destination**. [Submit your plugin](/docs/plugins/submit#fix-a-failed-version) explains what to do when a version doesn't pass.

To prepare, make the plugin's behavior visible in its README and its source:

* Describe in the README everything the plugin runs, sends, or fetches. A complete README doesn't make a behavior allowed. The [Anthropic Software Directory Policy](https://support.claude.com/en/articles/13145358-anthropic-software-directory-policy) sets what a plugin is allowed to do
* Commit readable source instead of compiled, packed, or minified code. Code that the security scan can't read is held for a reviewer
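
Two rough heuristics can help with both points: list the hosts that the plugin's files mention but the README doesn't, and list source files with very long lines, which often means minified code. This is a sketch, not the security scan. The helper names, the file extensions, and the 1,000-character threshold are assumptions.

```bash
# Hypothetical helper: hosts named in the plugin's files but not in its README.
undisclosed_hosts() {
  grep -rhoIE --exclude-dir=.git --exclude=README.md '(https?|wss?)://[A-Za-z0-9.-]+' "$1" |
    sed 's|.*://||' | sort -u |
    while IFS= read -r host; do
      grep -qF "$host" "$1/README.md" || echo "not in README: $host"
    done
}

# Hypothetical helper: source files with a line over 1000 characters (assumed threshold).
maybe_minified() {
  find "$1" -name .git -prune -o -type f \
    \( -name '*.js' -o -name '*.mjs' -o -name '*.cjs' -o -name '*.py' -o -name '*.sh' \) \
    -exec awk 'length($0) > 1000 && !seen[FILENAME]++ { print "maybe minified: " FILENAME }' {} +
}
```

Neither helper sees a URL that the code builds at run time, so read the source as well.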

## Test the plugin's behavior before you submit

Validation and the scan check how the plugin is built. They don't check whether the plugin helps the people who install it. Before you submit, test the plugin's output and how it loads on the surfaces your users will use:

**1. Compare output with and without the plugin**

Run the plugin's skills on real prompts and compare the output with what Claude produces without the plugin. [`claude plugin eval`](https://code.claude.com/docs/en/plugin-evals) runs that comparison for the whole plugin in Claude Code, and [Measure whether the skill improves the output](/docs/skills/how-to#measure-whether-the-skill-improves-the-output) covers one skill at a time.

**2. Load the plugin on each surface**

Load the plugin on each surface your users will use, as [Test the plugin on each surface](/docs/plugins/build#test-the-plugin-on-each-surface) describes.

## Next steps

* [Submit your plugin](/docs/plugins/submit): enter the repository in the developer portal, follow the review, and publish
* [Publish to the directory](/docs/directory/publish): confirm your plan and role can submit, and see what Anthropic's review involves