# Build your first plugin
Source: https://claude.com/docs/plugins/quickstart

Build a plugin with one skill and an optional MCP connector, test it in Claude Code, validate it, and push it to GitHub, so that you're ready to build and submit your own.

By the end of this quickstart, you have a working example plugin with one skill and, optionally, one remote MCP connector. You test it in Claude Code, validate it, and push it to GitHub, which is everything a plugin needs before you submit it to [Anthropic's directory](/docs/directory/publish). A plugin is a folder that packages skills, MCP connectors, commands, and agents, in any combination, so that people can add them all at once.

This quickstart is for developers who have Claude Code installed and want to learn the plugin format by building one. You can follow it with a product that has a remote MCP server, or with only a skill.

> [!NOTE]
>
> * If you want to make a plugin from a conversation without writing files, see [Create a plugin with Claude](/docs/plugins/create-with-claude)
> * If you want to distribute a plugin only inside your own organization, see [Roll out a plugin to your whole organization](/docs/plugins/org-rollout)
> * If you want to look up the folder layout, the manifest fields, or what each surface loads, see [Plugin structure and testing](/docs/plugins/build)

## Before you create the plugin

Check that you have each of these:

* **Claude Code**: [install Claude Code](https://code.claude.com/docs/en/setup). You use it to test and validate the plugin
* **A GitHub repository**: the directory reads plugins from repositories on github.com, and the repository must be public before the listing goes live

## Create the plugin

The steps in this section build a plugin named `expense-reports` for a fictional finance product whose MCP server is at `mcp.example.com`. Replace the names and values with your own.

**1. Write the manifest**

Create a folder named `expense-reports`, and create `.claude-plugin/plugin.json` inside it. Put only the manifest inside `.claude-plugin/`. Everything else goes at the plugin's top level.
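As a minimal sketch, assuming a POSIX shell such as bash on macOS or Linux, these commands create the folders for this layout. They also create the skill folder that step 2 uses, at the plugin's top level:

```bash theme={null}
# Assumes a POSIX shell. -p creates any missing parent folders.
# This folder holds only the manifest, plugin.json.
mkdir -p expense-reports/.claude-plugin

# Skills go at the plugin's top level, outside .claude-plugin/.
mkdir -p expense-reports/skills/file-expense
```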

This example manifest has the fields that every surface and the directory read:

```json theme={null}
{
  "name": "expense-reports",
  "displayName": "Expense Reports",
  "version": "1.0.0",
  "description": "File, track, and approve expense reports from a conversation, using your finance system's connector and your company's approval rules.",
  "author": { "name": "Example Corp", "url": "https://example.com" },
  "license": "MIT"
}
```

People install and refer to the plugin by its `name`. Use lowercase words joined by hyphens, make the name specific to your product, and never change it after release. [Manifest and plugin name](/docs/plugins/pre-submission-checklist#manifest-and-plugin-name) lists the directory's checks on the name.
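Because you should never change the name after release, it can help to check its format first. This sketch tests only for lowercase words joined by hyphens. The `is_hyphenated_name` helper is hypothetical, so treat the checklist as the source of truth:

```bash theme={null}
# Hypothetical helper: succeeds when $1 is lowercase words joined by single hyphens.
is_hyphenated_name() {
  # LC_ALL=C keeps [a-z] from matching uppercase letters in some locales.
  printf '%s\n' "$1" | LC_ALL=C grep -Eq '^[a-z]+(-[a-z]+)*$'
}

is_hyphenated_name "expense-reports" && echo "format ok"     # prints "format ok"
is_hyphenated_name "Expense Reports" || echo "fix the name"  # prints "fix the name"
```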

**2. Add a skill**

Create `skills/file-expense/SKILL.md`. A skill tells Claude when and how to do a task. The example calls the fictional `create_report` and `get_policy` tools from the MCP connector that you add in the next step. If your plugin has no connector, leave the tool calls out of your own skill:

```markdown theme={null}
---
name: file-expense
description: File an expense report. Use when the user mentions a receipt, reimbursement, or expense, or asks to submit spending for approval.
---

To file an expense:

1. Ask for the receipt if the user hasn't attached one, and read the amount, date, merchant, and currency from it.
2. Call the expenses connector's `create_report` tool with those fields. Default the category from the merchant type; ask only if it's ambiguous.
3. If the amount is over the user's approval limit (check with `get_policy`), add their manager as approver before submitting.
4. Reply with the report number and its approval status. Don't paste the full API response.
```

Claude uses the `description` line to decide when to load the skill, so name the situations in which a user needs it. [Create custom skills](/docs/skills/how-to) covers the frontmatter fields, resource files, scripts, and testing.
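To review those lines without opening each file, you can print the `name` and `description` of every skill in the plugin. This is a minimal sketch with a hypothetical `list_skill_descriptions` helper, and it assumes each value fits on one line, as in the example:

```bash theme={null}
# Hypothetical helper: prints the name and description lines from the
# frontmatter of each SKILL.md under the plugin folder given as $1.
# Assumption: each value is on a single line.
list_skill_descriptions() {
  for file in "$1"/skills/*/SKILL.md; do
    [ -f "$file" ] || continue  # skip the unmatched pattern when there are no skills
    awk '
      NR == 1 && $0 != "---" { exit }   # the file has no frontmatter
      NR > 1 && $0 == "---" { exit }    # the frontmatter ends here
      /^(name|description): / { print }
    ' "$file"
  done
}
```

From the folder that contains the plugin, run `list_skill_descriptions expense-reports` and check that each description names situations a user would recognize.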

**3. Add an MCP connector**

Skip this step if your plugin has only a skill. If your product has a remote MCP server, create `.mcp.json` at the plugin root and reference the server by URL:

```json theme={null}
{
  "mcpServers": {
    "expenses": {
      "type": "http",
      "url": "https://mcp.example.com/mcp"
    }
  }
}
```

There is no server at `mcp.example.com`, so this example connector fails to connect when you test the plugin. Replace the URL with your own server's, or leave `.mcp.json` out.

Don't put API keys or other secrets in this file, because every person who installs the plugin receives its files. On claude.ai and in Cowork, the entry is listed on the plugin's **Connectors** tab, where the user [adds or connects it](/docs/plugins/overview#bundled-connectors) and signs in through your server's OAuth flow. On Team and Enterprise plans, an Owner adds the connector for the organization, and members then connect with their own account.
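A keyword search can catch an obvious secret before you commit the file. This sketch uses a hypothetical `find_possible_secrets` helper, and its keyword list is an assumption. It can miss secrets and flag harmless lines, and it isn't the directory's security scan:

```bash theme={null}
# Hypothetical helper: prints lines in the file $1 that mention a credential
# keyword, and returns 1 when it finds any.
# Assumption: this keyword list is illustrative, not complete.
find_possible_secrets() {
  if grep -niE 'api[_-]?key|secret|token|password|authorization|bearer' "$1"; then
    echo "Review the lines above before you commit." >&2
    return 1
  fi
}
```

For the example `.mcp.json`, `find_possible_secrets expense-reports/.mcp.json` prints nothing, because the file holds only the server's name, type, and URL.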

**4. Write the README**

Create `README.md` in the plugin folder with at least 40 words. Words inside code blocks don't count. Say what the plugin does, how to use it, and what data it sends. The directory shows your README as the listing's description, and [README and license](/docs/plugins/pre-submission-checklist#readme-and-license) lists what validation checks.

This README covers those three points for the example plugin:

```markdown theme={null}
# Expense Reports

File, track, and approve expense reports from a conversation with Claude.

## Use it

Attach a receipt and ask Claude to file it. Claude reads the amount, date,
and merchant, files the report through the Expense Reports connector, and
replies with the report number. Ask what's waiting on you to list the
reports that need your approval.

## Data

The plugin sends receipt details and report fields to your Example Corp
account through mcp.example.com. It stores nothing itself.
```
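To estimate whether your README meets the 40-word minimum, count the words outside code blocks. The `count_readme_words` helper is hypothetical. It assumes code blocks use backtick fences at the start of a line, and the directory may count words differently, so leave a margin:

```bash theme={null}
# Hypothetical helper: prints an estimate of the words in $1 outside code blocks.
# Assumption: code blocks are fenced with three backticks at the start of a line.
count_readme_words() {
  awk '
    /^[`][`][`]/ { in_code = !in_code; next }   # a fence opens or closes a block
    !in_code {
      # Count only tokens with a letter or digit, so heading markers are skipped.
      for (i = 1; i <= NF; i++) if ($i ~ /[A-Za-z0-9]/) words++
    }
    END { print words + 0 }
  ' "$1"
}
```

Run `count_readme_words expense-reports/README.md`. By this count, the example README is well above 40 words.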

**5. Check the license**

The directory requires a `LICENSE` file in the plugin folder or `license` in `plugin.json`, and validation blocks a plugin that has neither. The example manifest sets `license`, which meets the requirement. If you remove that field, add a `LICENSE` file to the plugin folder instead.
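The either-or rule can be sketched as a local check. The `has_license` helper is hypothetical, and it only looks for the file or the key by text match, so it doesn't parse the JSON or check the license value:

```bash theme={null}
# Hypothetical helper: succeeds when the plugin folder $1 has a LICENSE file
# or its manifest contains a "license" key.
# Assumption: a text match on the key is enough for a quick local check.
has_license() {
  [ -f "$1/LICENSE" ] ||
    grep -q '"license"[[:space:]]*:' "$1/.claude-plugin/plugin.json"
}
```

For example, `has_license expense-reports || echo "add a license"` prints nothing for the example manifest.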

## Test the plugin in Claude Code

Load the plugin from your working copy before you push it. From the folder that contains `expense-reports`, start a Claude Code session with the plugin loaded:

```bash theme={null}
claude --plugin-dir ./expense-reports
```

In that session, your skill appears as `/expense-reports:file-expense`. If you added the connector, `/mcp` shows the server's connection state. With the example's `mcp.example.com` URL, the `expenses` server shows as failed because no server exists at that address, and Claude reports that it can't reach the server when the skill calls its tools.
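If the skill doesn't appear, one thing to rule out is a misplaced file. This sketch checks the folder against the layout on this page. The `check_layout` helper is hypothetical, and it assumes every folder under `skills/` is meant to be a skill:

```bash theme={null}
# Hypothetical helper: reports layout problems in the plugin folder $1
# and returns 1 when it finds any.
check_layout() {
  problems=0
  if [ ! -f "$1/.claude-plugin/plugin.json" ]; then
    echo "Missing .claude-plugin/plugin.json"
    problems=1
  fi

  # Only the manifest belongs inside .claude-plugin/.
  extra=$(find "$1/.claude-plugin" -mindepth 1 ! -name plugin.json 2>/dev/null || true)
  if [ -n "$extra" ]; then
    echo "Move out of .claude-plugin/: $extra"
    problems=1
  fi

  # Assumption: each folder under skills/ is a skill and needs a SKILL.md.
  for dir in "$1"/skills/*/; do
    [ -d "$dir" ] || continue
    if [ ! -f "${dir}SKILL.md" ]; then
      echo "Missing ${dir}SKILL.md"
      problems=1
    fi
  done
  return "$problems"
}
```

Run `check_layout ./expense-reports`. No output means the files are where this page puts them.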

To try the skill, describe one of the situations that its `description` line names, such as a receipt you want reimbursed, and check that Claude loads the skill.

To test the plugin on claude.ai and in Cowork as well, see [Test the plugin on each surface](/docs/plugins/build#test-the-plugin-on-each-surface).

## Validate the plugin

Run `claude plugin validate` on the folder to catch syntax and schema errors on your machine before you push:

```bash theme={null}
claude plugin validate ./expense-reports
```

The command prints `✔ Validation passed` when the manifest and the component files parse, and names the field to fix when they don't.

The plugin is checked at three points before it's listed. The portal checks more than the command does, so a plugin that passes the command can still fail in the portal:

* **The command**: checks the plugin for syntax and schema errors
* **Validate in the developer portal**: the **Validate** button in the [developer portal](https://claude.ai/directory/manage) runs every validation check. The directory's own checks, such as the README, license, and name checks, run there and not in the command
* **The scan after you submit**: checks the plugin's files again and runs a security scan

The [Plugin pre-submission checklist](/docs/plugins/pre-submission-checklist) lists every check and what each result means.

## Push the plugin to GitHub

The directory reads plugins from repositories on github.com, so the plugin folder goes in a GitHub repository.

**1. Create the repository**

Create an empty repository on github.com for the plugin. The repository must be public before the listing goes live.

**2. Remove system files**

Remove `.DS_Store`, `Thumbs.db`, `desktop.ini`, and `__MACOSX` entries from the plugin folder, and add them to `.gitignore`. Validation blocks a plugin that contains them.
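One way to do both, as a minimal sketch assuming a POSIX shell, is the hypothetical `remove_system_files` helper here. It deletes matching entries anywhere under the folder you pass, so check the path before you run it:

```bash theme={null}
# Hypothetical helper: deletes system files under the plugin folder $1
# and adds their names to its .gitignore.
remove_system_files() {
  touch "$1/.gitignore"
  for name in .DS_Store Thumbs.db desktop.ini __MACOSX; do
    # -prune stops find from descending into a matching folder such as __MACOSX.
    find "$1" -name "$name" -prune -exec rm -rf {} +
    # Add the name only if it isn't already a line in .gitignore.
    grep -qxF "$name" "$1/.gitignore" || echo "$name" >> "$1/.gitignore"
  done
}
```

Run `remove_system_files ./expense-reports` from the folder that contains the plugin. Running it again doesn't duplicate the `.gitignore` lines.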

**3. Commit and push**

From inside the `expense-reports` folder, commit the files and push them. The example pushes to a repository named `example-corp/expense-reports`, so replace that name with your own:

```bash theme={null}
git init -b main
git add .
git commit -m "Add the expense-reports plugin"
git remote add origin https://github.com/example-corp/expense-reports.git
git push -u origin main
```

The repository's page on github.com now shows `.claude-plugin/`, `skills/`, and the other plugin files at the repository root.

## Submit your own plugin

The `expense-reports` plugin you built on this page is a small demonstration of the format, so there's no reason to submit it: the directory is for plugins other people will use, and it refuses a name another organization has already listed. Use the same steps to build your own plugin, with its own name, skills, and connector.

When your plugin validates and is pushed to a public GitHub repository, submit it from the developer portal at [claude.ai/directory/manage](https://claude.ai/directory/manage): select **Submit new**, choose **Plugin bundle**, and follow [Submit a plugin](/docs/plugins/submit#submit-a-plugin) for each field and for what happens after you submit.

If your plugin points at a remote MCP server you run, [submit that server as a connector too](/docs/directory/publish#submit-your-plugin-and-your-mcp-server-as-a-connector). [Who can submit to the directory](/docs/directory/publish#confirm-you-can-submit-to-the-directory) lists the plan and role requirements.

## Next steps

* [Plugin structure and testing](/docs/plugins/build): look up the folder layout and manifest fields, and test on claude.ai and in Cowork
* [Plugin pre-submission checklist](/docs/plugins/pre-submission-checklist): fix each validation and scan finding before you submit
* [Submit a plugin](/docs/plugins/submit): fill in each portal field, then publish and update the listed plugin
* [Track your submission](/docs/directory/submission-status): check what your submission's status means and who acts next
* [Plugin feature support across platforms](/docs/plugins/platform-support): check which of the plugin's components load in chat, Cowork, and Claude Code
* [`claude plugin eval`](https://code.claude.com/docs/en/plugin-evals): write eval cases and compare the plugin's results against a run without the plugin