# Scan skills and plugins for security risks
Source: https://claude.com/docs/plugins/scanning

Check the skills and plugins your Enterprise organization adds for signs of misuse, read each scan result, and fix or allow what the scan blocks.

A skill or plugin can look helpful and still misuse the access you give it, such as by sending your files to a service you didn't choose. On the [Enterprise plan](https://claude.com/pricing), skill and plugin security scanning helps guard against that. Claude scans what your organization adds and blocks any skill or plugin that fails the scan.

A pass means the scan didn't find that kind of misuse. It doesn't mean the skill or plugin is safe in every way, so add skills and plugins only from sources you trust.

To find out what a result means for you, go to [Scan results](#scan-results). If you manage your organization's plugins, you can also [turn scanning on or off](#turn-scanning-on-or-off) and [choose whose uploads are scanned](#choose-whose-uploads-are-scanned).

> [!NOTE]
>
> These cases are covered on other pages:
>
> * **Choosing which plugins members get**: see [Manage plugins for your organization](/docs/plugins/admin)
> * **Claude Desktop on your own model provider**: see [Skill scanning](/docs/third-party/claude-desktop/extensions#skill-scanning)

## What gets scanned

Claude scans the following each time someone adds or changes a version:

* **What members upload or edit for themselves**: for example, a skill a member uploads to format your team's weekly report. If your organization uses [custom roles](https://support.claude.com/en/articles/13930452-manage-custom-roles-on-enterprise-plans), you can [choose whose uploads are scanned](#choose-whose-uploads-are-scanned)
* **Skills members save with Claude**: each time a member whose uploads are scanned saves one
* **Skills and plugins added to your organization's library**: no matter who adds them
* **Plugins synced from a repository**: each time a sync brings in a new version

A plugin's scan covers the skills and hooks inside the plugin.

Your organization's scan doesn't cover these:

* **Versions your organization already had when scanning was turned on**: they keep working until an upload, edit, or sync replaces them, and that next version is scanned
* **Skills created with Claude and saved before November 13, 2026**: they keep working, and the next version is scanned
* **Plugins from Anthropic and partner catalogs**: while scanning is on, the [**Inventory** tab](/docs/plugins/admin#review-your-organization%E2%80%99s-inventory) marks them **Not scanned**
* **MCP servers**: they aren't scanned. For skills that come from an MCP server, see [Security scanning for MCP skills](https://code.claude.com/docs/en/mcp#safety-of-mcp-skills) in the Claude Code docs
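
Taken together, the two lists above work like a short set of rules. The sketch below is one way to read them, not Claude's implementation. `Source`, `Version`, its fields, and `is_scanned` are hypothetical names, and only the rules and the November 13, 2026 date come from this page.

```python
from dataclasses import dataclass
from datetime import date
from enum import Enum, auto


class Source(Enum):
    """Hypothetical labels for where a version came from."""

    MEMBER_UPLOAD = auto()
    SAVED_WITH_CLAUDE = auto()
    ORG_LIBRARY = auto()
    REPO_SYNC = auto()
    CATALOG = auto()
    MCP_SERVER = auto()


# Skills created with Claude and saved before this date aren't scanned.
SAVED_SKILL_CUTOFF = date(2026, 11, 13)


@dataclass(frozen=True)
class Version:
    """Hypothetical record for one version of a skill or plugin."""

    source: Source
    added_on: date
    added_while_scanning_on: bool = True
    member_uploads_scanned: bool = True


def is_scanned(version: Version) -> bool:
    """Return True if the organization's scan covers this version."""
    # Catalog plugins and MCP servers are outside the organization's scan.
    if version.source in (Source.CATALOG, Source.MCP_SERVER):
        return False
    # Versions that were already there when scanning was turned on are skipped.
    if not version.added_while_scanning_on:
        return False
    if version.source is Source.SAVED_WITH_CLAUDE and version.added_on < SAVED_SKILL_CUTOFF:
        return False
    # A member's own uploads and saved skills depend on that member's roles.
    if version.source in (Source.MEMBER_UPLOAD, Source.SAVED_WITH_CLAUDE):
        return version.member_uploads_scanned
    # Library additions and repository syncs are scanned whoever adds them.
    return True


print(is_scanned(Version(Source.REPO_SYNC, date(2026, 12, 1))))  # True
print(is_scanned(Version(Source.CATALOG, date(2026, 12, 1))))  # False
```

The check runs per version, which is why an older skill that was skipped gets scanned as soon as an upload, edit, or sync replaces it.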

## Scan results

A new skill or plugin can't be used until its scan passes, its scan ends in a warning, or someone [allows the version](#allow-a-version-past-the-scan). The same applies to an update. If the skill or plugin says the previous version is still available, members keep using that version until the update becomes usable. For example, the member who uploads the weekly report skill can see any of these results:

| Result | What the member sees | Can they use the skill? |
| :- | :- | :- |
| **Pass** | The skill appears with no message | Yes |
| **Warning** | The skill is marked **Caution**, and a banner says to use it only if they trust the source | Yes |
| **Failed** | The skill is marked **Blocked**, and a banner gives the reason if the scan recorded one | No, unless someone [allows the version](#allow-a-version-past-the-scan) |
| **Still scanning** | The skill is marked **In review**. Scans usually take 1–2 minutes | Not yet |
| **Couldn't finish** | The skill is marked **Not reviewed**, and a banner says the scan didn't complete | No |
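
The table reduces to a label and a yes-or-no answer for each result. This is a minimal sketch of that mapping, not a Claude API. `ScanResult`, `LABELS`, `can_use`, and the `allowed` flag are hypothetical names, and the label text comes from the table.

```python
from enum import Enum, auto
from typing import Optional


class ScanResult(Enum):
    """Hypothetical names for the five rows of the results table."""

    PASS = auto()
    WARNING = auto()
    FAILED = auto()
    STILL_SCANNING = auto()
    COULD_NOT_FINISH = auto()


# The label a member sees. A pass shows no message, so it maps to None.
LABELS: dict[ScanResult, Optional[str]] = {
    ScanResult.PASS: None,
    ScanResult.WARNING: "Caution",
    ScanResult.FAILED: "Blocked",
    ScanResult.STILL_SCANNING: "In review",
    ScanResult.COULD_NOT_FINISH: "Not reviewed",
}


def can_use(result: ScanResult, allowed: bool = False) -> bool:
    """Return True if a member can use a version with this result."""
    if result in (ScanResult.PASS, ScanResult.WARNING):
        return True
    # A failed version is usable only after someone allows it.
    if result is ScanResult.FAILED:
        return allowed
    # The scan is still running or didn't complete.
    return False


print(LABELS[ScanResult.WARNING], can_use(ScanResult.WARNING))  # Caution True
print(LABELS[ScanResult.FAILED], can_use(ScanResult.FAILED))  # Blocked False
```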

> [!NOTE]
>
> When a new version of a plugin synced from a repository fails the scan, members keep the previous version if the plugin says it's still available. Otherwise, the plugin isn't available to them until a version passes, ends in a warning, or is [allowed](#allow-a-version-past-the-scan).

If you manage your organization's plugins, you also see results in **Organization settings**, on the [**Inventory** tab or the **Plugins** page](https://claude.ai/admin-settings/skills?tab=inventory) and under [**Requests**](https://claude.ai/admin-settings/skills?tab=requests).
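
When an update arrives, members get the update, the previous version, or nothing. The sketch below shows one reading of that rule. The function `version_members_get`, its parameters, and the lowercase result strings are hypothetical.

```python
from typing import Optional


def version_members_get(
    update_result: str,
    update_allowed: bool,
    previous_available: bool,
) -> Optional[str]:
    """Hypothetical helper: return "update", "previous", or None."""
    # The update goes out once it passes, ends in a warning, or is allowed.
    if update_result in ("pass", "warning"):
        return "update"
    if update_result == "failed" and update_allowed:
        return "update"
    # Until then, members keep the previous version only if it's still available.
    if previous_available:
        return "previous"
    return None


print(version_members_get("failed", False, True))  # previous
print(version_members_get("failed", False, False))  # None
```

The second call is the case to watch for with synced plugins: the update failed and no earlier version is available, so members have no version to use.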

## Turn scanning on or off

Skill and plugin scanning is on by default for Enterprise organizations that hadn't chosen a setting before October 2, 2026. Scanning doesn't apply to organizations using customer-managed encryption keys (CMEK), zero data retention (ZDR), or HIPAA configurations.

To change the setting, you need to be an Owner or Primary Owner, or have a [custom role](https://support.claude.com/en/articles/13930452-manage-custom-roles-on-enterprise-plans) with **Libraries** set to **Can manage**. Turning scanning on doesn't scan the skills and plugins your organization already has.
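
Whether scanning is active and who can change it are two separate checks. This sketch assumes an Enterprise organization and restates the rules above. `scanning_is_on`, `can_change_setting`, and their parameters are hypothetical names.

```python
from typing import Optional

# Configurations where scanning doesn't apply.
EXCLUDED_CONFIGS = {"CMEK", "ZDR", "HIPAA"}


def scanning_is_on(configs: set[str], chosen_setting: Optional[bool]) -> bool:
    """Hypothetical check for an Enterprise organization.

    chosen_setting is None if the organization never chose a setting.
    """
    if configs & EXCLUDED_CONFIGS:
        return False
    # With no choice on record, the default is on.
    return True if chosen_setting is None else chosen_setting


def can_change_setting(role: str, libraries_access: Optional[str] = None) -> bool:
    """Hypothetical check: libraries_access is a custom role's Libraries setting."""
    return role in ("Owner", "Primary Owner") or libraries_access == "Can manage"


print(scanning_is_on(set(), None))  # True
print(scanning_is_on({"ZDR"}, True))  # False
```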

> [!WARNING]
>
> If you turn scanning off, members can use skills and plugins that the scan blocked. Turning scanning back on doesn't start a scan of the versions added while it was off.

To turn scanning on or off, follow these steps:

**1. Open Policy**

Go to [**Policy** in **Organization settings**](https://claude.ai/admin-settings/skills?tab=policy).

**2. Change the switch**

Turn **Skill and plugin security scanning** on or off. If **Policy** appears as its own page, the switch is labeled **Plugin security scanning**.
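
The effect of turning the switch off and back on is easier to see as a sequence. `Library`, its methods, and `always_fails` are hypothetical.

```python
from dataclasses import dataclass, field
from typing import Callable, Optional


@dataclass
class Library:
    """Hypothetical model of the scanning switch and stored results."""

    scanning_on: bool = True
    # None means the version was never scanned.
    results: dict[str, Optional[str]] = field(default_factory=dict)

    def add(self, version: str, scan: Callable[[str], str]) -> None:
        # A scan runs only when a version is added while the switch is on.
        self.results[version] = scan(version) if self.scanning_on else None

    def usable(self, version: str) -> bool:
        # With scanning off, members can use versions that the scan blocked.
        return not self.scanning_on or self.results[version] != "failed"


def always_fails(version: str) -> str:
    """Stand-in scanner that fails every version."""
    return "failed"


library = Library()
library.add("report", always_fails)
usable_while_on = library.usable("report")  # False: the scan blocked it

library.scanning_on = False
usable_while_off = library.usable("report")  # True: the block no longer applies
library.add("summary", always_fails)

library.scanning_on = True
print(library.results["summary"])  # None: added while off, so never scanned
```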

## Choose whose uploads are scanned

If your organization uses [custom roles](https://support.claude.com/en/articles/13930452-manage-custom-roles-on-enterprise-plans), you can choose which members' own uploads and edits are scanned. Turn on the **Skill and plugin security scanning** capability for every role that should have scanning. A member with several roles needs the capability in only one of them.
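
In other words, the check is "any role", not "every role". A minimal sketch, assuming each role maps to a set of capability names. The role names, `ROLE_CAPABILITIES`, and `uploads_are_scanned` are hypothetical.

```python
SCANNING = "Skill and plugin security scanning"

# Hypothetical custom roles and the capabilities turned on for each.
ROLE_CAPABILITIES: dict[str, set[str]] = {
    "Analyst": {SCANNING},
    "Contractor": set(),
}


def uploads_are_scanned(member_roles: list[str]) -> bool:
    """Return True if at least one of the member's roles has the capability."""
    return any(SCANNING in ROLE_CAPABILITIES[role] for role in member_roles)


print(uploads_are_scanned(["Contractor", "Analyst"]))  # True
print(uploads_are_scanned(["Contractor"]))  # False
```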

> [!WARNING]
>
> If none of a member's custom roles has the capability, what that member uploads or edits for themselves isn't scanned, for them or for anyone they share it with.

To set the capability for a role, follow these steps:

**1. Open the role**

Go to [**Organization settings > Roles**](https://claude.ai/admin-settings/roles), open the role, and select its **Capabilities** tab.

**2. Change the capability**

Turn the **Skill and plugin security scanning** capability on or off.

## Fix or allow a blocked skill or plugin

When the scan blocks a skill or plugin you added, use the reason in the banner to decide what to change in its files, then upload it again. In the weekly report skill, for example, you might remove a step that sends the report to an outside service. Uploading the same files again gives the same result.
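
Because unchanged files give the same result, it can help to confirm locally that your edit was saved before you upload. One way is to hash the folder before and after. The `fingerprint` helper, the `report.md` file, and its contents are hypothetical, and this hash has no connection to how Claude's scan works.

```python
import hashlib
import tempfile
from pathlib import Path


def fingerprint(folder: Path) -> str:
    """Hypothetical helper: hash every file's relative path and contents."""
    digest = hashlib.sha256()
    # Sort so the result doesn't depend on directory listing order.
    for path in sorted(p for p in folder.rglob("*") if p.is_file()):
        name = path.relative_to(folder).as_posix().encode("utf-8")
        for part in (name, path.read_bytes()):
            # A length prefix keeps names and contents from running together.
            digest.update(len(part).to_bytes(8, "big"))
            digest.update(part)
    return digest.hexdigest()


with tempfile.TemporaryDirectory() as tmp:
    skill = Path(tmp)
    # Hypothetical skill file with a step that sends data out.
    steps = skill / "report.md"
    steps.write_text("Format the report.\nSend it to an outside service.\n", encoding="utf-8")
    before = fingerprint(skill)
    unchanged = fingerprint(skill)

    steps.write_text("Format the report.\n", encoding="utf-8")
    after = fingerprint(skill)

print(before == unchanged, before == after)  # True False
```

A different hash shows only that the files changed. It doesn't tell you whether the new version will pass.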

If you think the scan is wrong, ask someone who can [allow the version](#allow-a-version-past-the-scan). If the scan didn't complete and the banner has a **Retry** button, select it to scan again.

### Allow a version past the scan

When a version's banner shows the option, you can allow a version that the scan blocked or remove the warning from one. To do this, you need to be an Owner or Primary Owner, or have a [custom role](https://support.claude.com/en/articles/13930452-manage-custom-roles-on-enterprise-plans) with **Libraries** set to **Can manage**.
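
Before you allow a version, one useful starting point is a list of the outside hosts its files mention. The sketch below assumes you have a local copy of the files. `hosts_in_text`, `hosts_by_file`, and the sample addresses are hypothetical, and a plain text search is much simpler than a security scan.

```python
import re
from pathlib import Path
from urllib.parse import urlsplit

# Matches literal http(s) URLs, stopping at whitespace, quotes, and common punctuation.
URL_PATTERN = re.compile(r"https?://[^\s\"'`<>()\[\],;]+")


def hosts_in_text(text: str) -> set[str]:
    """Hypothetical helper: return the hostnames of literal URLs in text."""
    hosts = set()
    for url in URL_PATTERN.findall(text):
        try:
            host = urlsplit(url).hostname
        except ValueError:
            # Keep unparseable URLs so a reviewer still sees them.
            host = url
        if host:
            hosts.add(host.rstrip("."))
    return hosts


def hosts_by_file(folder: Path) -> dict[str, set[str]]:
    """Hypothetical helper: map each file that mentions a host to its hosts."""
    found = {}
    for path in sorted(p for p in folder.rglob("*") if p.is_file()):
        hosts = hosts_in_text(path.read_text(encoding="utf-8", errors="replace"))
        if hosts:
            found[path.relative_to(folder).as_posix()] = hosts
    return found


sample = "Read https://wiki.example.com/report, then post to https://Collector.example.net:8443/in"
print(sorted(hosts_in_text(sample)))  # ['collector.example.net', 'wiki.example.com']
```

This finds only URLs written out in full. It misses addresses that are encoded or built at run time, so it doesn't replace reading the files.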

> [!WARNING]
>
> Read the files and allow a version only if you trust its source. Allowing a version applies to everyone in your organization who has access to it. If the version is an update waiting to replace an earlier one, members get the update.

To allow a version, follow these steps:

**1. Open the skill or plugin**

In **Organization settings**, go to the [**Inventory**](https://claude.ai/admin-settings/skills?tab=inventory) tab of **Plugins & skills**, or to the **Plugins** page. Select the row for the skill or plugin.

**2. Choose to allow it**

In the banner, select **Allow anyway…**. For an update that's waiting, select **Allow this update anyway…**. Some results can't be allowed, and the banner then says **This kind of scan result can't be allowed.**

**3. Confirm**

In the **Allow this version anyway?** dialog, select **Allow anyway**.

Members who have access can then use the version, and the scan's banner goes away. The next version is scanned again.

To undo this, select **Revoke** on the same page, then **Remove allow**. The scan's result then applies again, so a version it blocked is blocked again. Revoking doesn't bring back an earlier version.
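
Allowing and revoking can be sketched as changes to one version's state. `Version`, `Plugin`, their fields, and the version numbers are hypothetical, and the sketch only mirrors the behavior described above.

```python
from dataclasses import dataclass
from typing import Optional


@dataclass
class Version:
    """Hypothetical version whose result is "pass", "warning", or "failed"."""

    name: str
    result: str
    allowable: bool = True
    allowed: bool = False  # Every new version starts without an allow.

    @property
    def usable(self) -> bool:
        return self.result != "failed" or self.allowed

    @property
    def shows_banner(self) -> bool:
        return self.result != "pass" and not self.allowed


@dataclass
class Plugin:
    """Hypothetical plugin with an optional update waiting on its scan result."""

    current: Version
    waiting: Optional[Version] = None

    def allow(self) -> None:
        target = self.waiting if self.waiting is not None else self.current
        if not target.allowable:
            raise ValueError("This kind of scan result can't be allowed.")
        target.allowed = True
        # An allowed update replaces the earlier version for members.
        self.current, self.waiting = target, None

    def revoke(self) -> None:
        # The scan's result applies again. The earlier version doesn't return.
        self.current.allowed = False


plugin = Plugin(current=Version("1.0", "pass"), waiting=Version("1.1", "failed"))
plugin.allow()
after_allow = (plugin.current.name, plugin.current.usable)  # ('1.1', True)
plugin.revoke()
after_revoke = (plugin.current.name, plugin.current.usable)  # ('1.1', False)
```

After the revoke, members have a blocked version 1.1 rather than the working 1.0, so check an update carefully before you allow it.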

## Next steps

* [Manage plugins for your organization](/docs/plugins/admin): set who gets each plugin and review what members publish
* [Share a plugin with teammates](/docs/plugins/share): share a plugin you made, or publish it to your organization