# Share a plugin with teammates
Source: https://claude.com/docs/plugins/share

Share a plugin you made with specific people in your Team or Enterprise organization, or publish it to your organization's library.

On a Team or Enterprise plan, you can distribute a [plugin](/docs/plugins/overview) you made to other people in your organization in two ways. You can share it with specific people yourself, or you can publish it to your organization's library, where an Owner decides who can find and install it.

This page is for someone on a Team or Enterprise plan who created or uploaded a plugin, for example with [Create a plugin with Claude](/docs/plugins/create-with-claude).

> [!NOTE]
>
> * If you're an Owner reviewing what members publish, see [Manage plugins for your organization](/docs/plugins/admin)
> * If you want a wider audience than your organization, see [Plugin structure and testing](/docs/plugins/build) and [Publish to the directory](/docs/directory/publish)

To give the plugin to people you name, go to [Share a plugin with specific people](#share-a-plugin-with-specific-people). To reach the whole organization, go to [Publish a plugin to your organization](#publish-a-plugin-to-your-organization).

## Share a plugin with specific people

On a Team or Enterprise plan, you can give a plugin you created or uploaded directly to specific people in your organization. You don't need an Owner, and nothing is published or reviewed.

### Choose how to distribute a plugin

You can distribute the plugin to specific people, to your organization's library, to someone outside your organization, or to a wider audience:

* **Share**: specific people in your organization get the plugin from you directly
* **Publish to org**: the plugin goes to your organization's library, where an Owner decides who can find and install it. See [Publish a plugin to your organization](#publish-a-plugin-to-your-organization)
* **The plugin file**: someone in another organization or on a personal plan adds the `.plugin` file or a zip of the plugin with [**Add > Upload plugin**](/docs/plugins/overview#upload-a-plugin-file). It becomes a separate plugin on their account
* **A marketplace or the directory**: for a wider audience, put the plugin in a Git repository as a folder, as [Plugin structure and testing](/docs/plugins/build) describes, then share it through [your own marketplace](https://code.claude.com/docs/en/plugins/create-marketplace) or [the directory](/docs/directory/publish)
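If you keep the plugin as a folder and want to send someone a zip of it, a short script can build the archive. This is a minimal sketch using Python's standard `zipfile` module. The `zip_plugin` helper is hypothetical, and it places the folder's contents at the root of the zip.

```python
import zipfile
from pathlib import Path


def zip_plugin(plugin_dir: Path, out_dir: Path) -> Path:
    """Hypothetical helper: zip a plugin folder and return the archive path."""
    plugin_dir = plugin_dir.resolve()
    out_dir = out_dir.resolve()
    out_dir.mkdir(parents=True, exist_ok=True)
    archive = out_dir / f"{plugin_dir.name}.zip"

    with zipfile.ZipFile(archive, "w", zipfile.ZIP_DEFLATED) as zf:
        for path in sorted(plugin_dir.rglob("*")):
            rel = path.relative_to(plugin_dir)
            # Skip directories, Git metadata, and the archive being written.
            if not path.is_file() or ".git" in rel.parts or path == archive:
                continue
            # The folder's contents sit at the root of the zip.
            zf.write(path, arcname=rel.as_posix())
    return archive
```

For example, `zip_plugin(Path("my-plugin"), Path("dist"))` writes `dist/my-plugin.zip`, where both folder names are placeholders. Skipping `.git` keeps your repository history out of the file you send.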

### Share the plugin

When you share a plugin, each person you name gets it in their list of plugins. To share with specific people:

**1. Open the plugin and select Share**

Open the plugin from [your plugins](https://claude.ai/customize/plugins/yours) in claude.ai or the desktop app, and select **Share** at the top of its page. The plugin's menu in your plugins list has the same **Share** item.

**2. Add people**

Add each person by name or email address, then confirm the share.

### What the people you share with get

**Share** reaches only members of your organization, and the people you share with can use the plugin but not change it:

* **Who you can share with**: members of the organization you're in
  * **Someone who isn't a member yet**: if you enter their email address, they're invited to join your organization first, provided your organization lets members send invitations
  * **A user group**: on an Enterprise plan, you can also add a user group if an Owner has turned on **Share with groups**
  * **Someone in another organization or on a personal plan**: send them the plugin file instead
  * **The whole organization**: **Share** has no option for this. To reach everyone, [publish the plugin to your organization](#publish-a-plugin-to-your-organization)
* **What they see**: a notice in claude.ai that you shared the plugin, and the plugin listed among their plugins
* **What stays off**: the following stay turned off until the person turns them on:
  * **On a Team plan**: anything you share
  * **On an Enterprise plan**: a plugin with more than one skill, or with commands, agents, hooks, or connectors
  * **Through a user group**: anything that reaches the person only through a user group
* **What can arrive turned on**: on an Enterprise plan, [a skill you share on its own](/docs/skills/how-to#share-or-package-your-skill) can arrive turned on for a person you name, even if your list shows the skill as a plugin. For this to happen, [security scanning](/docs/plugins/admin#policy) must be on for your organization, and the skill's scan must pass with no warning. Their notice then says that the skill is on, and they can turn it off
* **What they do**: if the plugin is turned off, they open it and turn it on. When the plugin includes something that runs on their computer, such as a local MCP server or a hook, Claude asks them to confirm first
* **What they can change**: nothing in the plugin. They can view it, turn it on or off, and use it. It stays in their list for as long as you share it
* **Your later edits**: people who have the plugin turned on get your new version wherever they use Claude, including chat on the web. A new version can turn the plugin off for them, for example when it adds a hook. They can turn it back on
* **Connectors**: your connector sign-ins aren't shared. Each person adds or connects the plugin's connectors with their own account, as [Bundled connectors](/docs/plugins/overview#bundled-connectors) describes
* **The link**: **Copy link** in the share dialog copies a link to the plugin's page, which only people you've shared the plugin with can open. When a published copy is available to everyone in your organization, **Copy link** copies a link to that copy instead, which anyone in your organization can open
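The rules for what stays off and what can arrive turned on combine plan, recipient, contents, and scan result, so they can be easier to follow as a single check. This is a sketch of those rules as this page states them, not Claude's actual logic or API. The `Share` class, its fields, and `can_arrive_on` are hypothetical names.

```python
from dataclasses import dataclass


@dataclass(frozen=True)
class Share:
    """Hypothetical model of one share to one person."""
    plan: str                  # "team" or "enterprise"
    named_directly: bool       # False if it reaches them only through a user group
    skill_count: int
    # Any of: "commands", "agents", "hooks", "connectors"
    other_components: frozenset = frozenset()
    scanning_on: bool = False  # security scanning is on for the organization
    scan_clean: bool = False   # the scan passed with no warning


def can_arrive_on(share: Share) -> bool:
    """Return True if the share can arrive turned on for the recipient."""
    if share.plan != "enterprise":
        return False  # On a Team plan, everything arrives off.
    if not share.named_directly:
        return False  # Group-only shares arrive off.
    if share.skill_count != 1 or share.other_components:
        return False  # Only a single skill shared on its own qualifies.
    return share.scanning_on and share.scan_clean


skill = Share("enterprise", True, 1, scanning_on=True, scan_clean=True)
print(can_arrive_on(skill))  # True
```

Every condition must hold at once, so adding a hook or a second skill to the same share makes it arrive turned off.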

### Stop sharing a plugin

When you stop sharing a plugin with someone, the plugin stops loading for them. To stop sharing, select **Share** again and remove the person from the list of people with access.

### If you can't share a plugin

You can share only a plugin you created or uploaded yourself, not one you added from a marketplace or one that your organization provides. If **Share** appears on any other plugin, it only copies a link to the plugin's page or shows who has access. Even on your own plugin, you can't share in these cases:

* **The share dialog says "Direct sharing is turned off for your organization"**: sharing between members is off for your organization or for your role. Ask an Owner to turn it on, and point them to [Let members share plugins with each other](/docs/plugins/admin#let-members-share-plugins-with-each-other). Until an Owner turns it on, you can open **Share** to remove people, but you can't add anyone
* **Share is missing and plugins and skills are turned off for your organization**: ask an Owner to turn them on, and point them to [Turn plugins and skills off for everyone](/docs/plugins/admin#turn-plugins-and-skills-off-for-everyone)
* **Share is missing or only copies a link, and the plugin hasn't passed your organization's security scan**: you can't share it while the scan runs, after the scan blocks it, or when the scan can't finish
* **You're on a personal plan**: sharing with specific people needs a Team or Enterprise plan. **Share** either offers an upgrade to a Team plan or doesn't appear
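These cases can be read as a checklist that you work through until one matches. The sketch below is illustrative only: `share_blocker`, its parameters, and the scan state names are hypothetical.

```python
from typing import Optional

# Hypothetical labels for the scan outcomes that prevent sharing.
BLOCKING_SCAN_STATES = {"running", "blocked", "unfinished"}


def share_blocker(
    *,
    plan: str,
    created_or_uploaded: bool,
    plugins_enabled: bool,
    direct_sharing_enabled: bool,
    scan_state: Optional[str] = None,
) -> Optional[str]:
    """Return the first reason you can't share, or None if none applies."""
    if plan not in {"team", "enterprise"}:
        return "needs a Team or Enterprise plan"
    if not created_or_uploaded:
        return "not a plugin you created or uploaded"
    if not plugins_enabled:
        return "plugins and skills are off: ask an Owner"
    if not direct_sharing_enabled:
        return "direct sharing is off: ask an Owner"
    if scan_state in BLOCKING_SCAN_STATES:
        return "the plugin hasn't passed the security scan"
    return None


print(share_blocker(plan="team", created_or_uploaded=True,
                    plugins_enabled=True, direct_sharing_enabled=False))
# direct sharing is off: ask an Owner
```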

## Publish a plugin to your organization

Publishing puts your plugin in your organization's library, where an Owner decides who can find and install it. It's available on Team and Enterprise plans, and whether you can do it depends on the **Publishing** setting an Owner has chosen for your organization.

Sharing reaches only the people you name and needs no approval. Publishing can reach the whole organization, and under the **Requires review** setting it waits for an Owner to approve it. If you can approve what members publish, your own plugin can skip that review.

To publish, open the plugin from [your plugins](https://claude.ai/customize/plugins/yours) and select **Publish to org** at the top of its page. What happens next depends on the **Publishing** setting:

* **Requires review**: you submit the plugin for review and propose how it installs for members: **Available to install**, **Installed by default**, or **Required**. The version you submit is frozen, so edits you make afterward aren't part of the request. The reviewer sees your proposed install option and can change it before approving. An Owner approves or denies the request, and you can't approve your own submission. You get the decision by email
* **Open**: the plugin is published without review. If your organization scans what members publish, the plugin goes live after the security scan passes
* **Off**: your organization doesn't accept plugins from members, and **Publish to org** doesn't appear on your plugin

On a Team plan, the **Publishing** setting is **Open** unless an Owner has changed it. [Review plugins that members publish](/docs/plugins/admin#review-plugins-that-members-publish) lists the default for each plan.
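The three **Publishing** settings can be sketched as a function from the setting to the immediate result of selecting **Publish to org**. This is a reading of the rules on this page, not a real API. The `Publishing` enum, `publish_outcome`, and the result strings are hypothetical.

```python
from enum import Enum


class Publishing(Enum):
    """Hypothetical stand-in for the organization's Publishing setting."""
    REQUIRES_REVIEW = "Requires review"
    OPEN = "Open"
    OFF = "Off"


def publish_outcome(
    setting: Publishing,
    *,
    skips_review: bool = False,  # you can approve what members publish and skip review
    org_scans: bool = False,     # the organization scans what members publish
    scan_passed: bool = False,
) -> str:
    if setting is Publishing.OFF:
        return "unavailable"  # Publish to org doesn't appear.
    if setting is Publishing.REQUIRES_REVIEW:
        return "review skipped" if skips_review else "waiting for review"
    if org_scans and not scan_passed:
        return "held until the scan passes"
    return "published"


print(publish_outcome(Publishing.OPEN, org_scans=True))  # held until the scan passes
```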

You see the result on the plugin's own page, which shows whether the submission is waiting for review, denied, or published:

* **While it's waiting**: you can withdraw it from the plugin's page
* **If it's denied**: the page shows the date and the reviewer's reason, and **Publish to org** is available again so that you can revise the plugin and submit a new request
* **After a version is published**: later edits reach your organization only when you publish again
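Under **Requires review**, these states form a small state machine in which the submitted version is frozen and your working copy keeps changing. This minimal sketch shows why an edit made after you submit doesn't reach your organization. The `PublishFlow` class, its methods, and the names and version labels in the example are hypothetical.

```python
from dataclasses import dataclass
from typing import Optional


@dataclass
class PublishFlow:
    """Hypothetical model of one plugin under the Requires review setting."""
    author: str
    working: str                     # the version you're editing
    submitted: Optional[str] = None  # frozen copy waiting for review
    published: Optional[str] = None  # the version your organization gets
    denial_reason: Optional[str] = None

    def submit(self) -> None:
        self.submitted = self.working  # freeze the current version
        self.denial_reason = None

    def withdraw(self) -> None:
        self._take_pending()

    def approve(self, reviewer: str) -> None:
        if reviewer == self.author:
            raise PermissionError("you can't approve your own submission")
        self.published = self._take_pending()

    def deny(self, reason: str) -> None:
        self._take_pending()
        self.denial_reason = reason  # you can revise and submit again

    def _take_pending(self) -> str:
        # Clear the pending request and return its frozen version.
        if self.submitted is None:
            raise ValueError("no request is waiting for review")
        version, self.submitted = self.submitted, None
        return version


flow = PublishFlow(author="member", working="v1")
flow.submit()
flow.working = "v2"    # an edit made after submitting
flow.approve("owner")
print(flow.published)  # v1
```

In this model, `v2` reaches the organization only after another `submit` and `approve`, which matches the rule that later edits need to be published again.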

## Next steps

* [Create a plugin with Claude](/docs/plugins/create-with-claude): make a plugin in claude.ai or the desktop app with Claude's help
* [Manage plugins for your organization](/docs/plugins/admin): if you're an Owner, turn sharing and publishing on or off for members
* [Plugin structure and testing](/docs/plugins/build): write the plugin as a folder for a marketplace or the directory