# Submit your plugin
Source: https://claude.com/docs/plugins/submit

Submit a plugin from a GitHub repository to Anthropic's directory through the developer portal, follow its review, publish it, and release updates.

To list a plugin in [Anthropic's directory](/docs/directory/publish), you submit it from a GitHub repository through the developer portal at [claude.ai/directory/manage](https://claude.ai/directory/manage). Anthropic checks each version before it can go live, and people can then add the plugin from claude.ai and use it in chat, Cowork, and Claude Code.

Use this page if your plugin is already in a GitHub repository and you want it listed. If the plugin references a remote MCP server you run, submit that server as an MCP connector too, as [Submit your plugin, and your MCP server as a connector](/docs/directory/publish#submit-your-plugin-and-your-mcp-server-as-a-connector) explains.

> [!NOTE]
>
> * To build the plugin first, see [Plugin structure and testing](/docs/plugins/build)
> * To share it without a public listing, see [Share a plugin with teammates](/docs/plugins/share) or [Roll out a plugin to your whole organization](/docs/plugins/org-rollout)
> * If you submitted through the earlier Claude Console form, see [Move an earlier submission to the developer portal](/docs/directory/publish#move-an-earlier-submission-to-the-developer-portal)

## Before you submit a plugin

You need the following to submit from the developer portal on claude.ai:

* **A GitHub repository that holds the plugin, and your GitHub account connected on claude.ai.** The directory reads plugins from repositories on github.com. The portal checks that your connected GitHub account can push to the repository, so [connect it first](#connect-your-github-account). The repository can stay private while you validate and submit, and must be public before the listing goes live. See [Submit from a private repository](#submit-from-a-private-repository)
* **A plan and role that can submit.** See [who can submit to the directory](/docs/directory/publish#confirm-you-can-submit-to-the-directory)

Every plugin in the directory must comply with the [Anthropic Software Directory Terms](https://support.claude.com/en/articles/13145338-anthropic-software-directory-terms) and the [Anthropic Software Directory Policy](https://support.claude.com/en/articles/13145358-anthropic-software-directory-policy).

Before you open the portal, work through the [plugin pre-submission checklist](/docs/plugins/pre-submission-checklist). It covers what the directory's checks look for in `plugin.json`, the README, the license, and the rest of the plugin folder. To catch formatting and structure problems early, run `claude plugin validate ./<plugin-folder>` in your terminal from the folder that contains the plugin folder. The portal's **Validate** step runs more checks than the command does, so a clean local run doesn't guarantee that **Validate** passes.
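
If you want to run the local check from a script, one minimal sketch follows. It runs the command from the plugin's parent folder. The helper names are hypothetical, and it assumes `claude` is on your `PATH`.

```python
import subprocess
from pathlib import Path


def validate_command(plugin_dir):
    """Hypothetical helper: return the command and the folder to run it from."""
    plugin = Path(plugin_dir).resolve()
    # Run from the parent folder and pass the plugin as ./<plugin-folder>.
    return ["claude", "plugin", "validate", f"./{plugin.name}"], plugin.parent


def validate_locally(plugin_dir):
    """Hypothetical helper: run the local check."""
    args, cwd = validate_command(plugin_dir)
    subprocess.run(args, cwd=cwd)
```

For example, `validate_locally("plugins/my-plugin")` would run `claude plugin validate ./my-plugin` from `plugins/`.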

## Submit a plugin

Each plugin folder is its own submission in the developer portal at [claude.ai/directory/manage](https://claude.ai/directory/manage), so a repository that holds several plugins needs one submission for each.
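
To count the submissions a repository needs, you can list every folder that holds `.claude-plugin/plugin.json`. This is a minimal sketch that runs against a local clone; `find_plugin_paths` is a hypothetical helper, not part of any Anthropic tool.

```python
from pathlib import Path


def find_plugin_paths(repo_root):
    """Hypothetical helper: list plugin folders relative to the repository root."""
    root = Path(repo_root)
    paths = []
    for manifest in root.rglob("plugin.json"):
        # Skip any plugin.json that isn't inside a .claude-plugin folder.
        if manifest.parent.name != ".claude-plugin":
            continue
        relative = manifest.parent.parent.relative_to(root).as_posix()
        # An empty string stands for a plugin at the repository root.
        paths.append("" if relative == "." else relative)
    return sorted(paths)
```

Each entry in the result is one submission, and its value is the plugin path you would enter for it.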

**1. Open the portal**

1. Open the [developer portal](https://claude.ai/directory/manage) and select **Submit new**.
2. When the portal asks **What would you like to submit?**, select **Plugin bundle**.

> [!NOTE]
>
> The other option, **MCP connector**, submits one remote MCP server as its own connector listing. If your plugin references an MCP server you built and you haven't submitted that server yet, submit it separately with **MCP connector** by following [Submit your connector](/docs/connectors/building/submission). [Submit your plugin, and your MCP server as a connector](/docs/directory/publish#submit-your-plugin-and-your-mcp-server-as-a-connector) explains why you submit both.

**2. Enter the source and validate**

On the **Source** step, fill in the fields:

* **Repository**: the GitHub repository's URL, or `owner/repo`. If you paste a link to a folder on a branch, the portal fills in the path and branch for you
* **Plugin path (optional)**: the folder that holds `.claude-plugin/plugin.json`, if the plugin isn't at the repository root
* **Branch or tag (optional)**: the branch or tag that the directory follows for new versions, which the portal calls the tracked branch or tag. Leave the field empty to follow the repository's default branch. A tag stays on its commit until you change the tag. If the branch name contains a slash, don't paste a folder link. Instead, type the name in this field or enter `owner/repo@branch` in **Repository**
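
A GitHub folder link doesn't mark where the branch name ends and the folder path begins. This sketch lists every way to read such a link. The URL, the branch name, and `possible_splits` are hypothetical, and the sketch doesn't reproduce how the portal parses links.

```python
from urllib.parse import urlparse


def possible_splits(folder_url):
    """Hypothetical helper: list every (branch, path) reading of a folder link."""
    parts = urlparse(folder_url).path.strip("/").split("/")
    _owner, _repo, marker, *rest = parts
    if marker != "tree" or not rest:
        raise ValueError("expected a .../tree/<branch>/<path> link")
    # The branch can end after any segment, so each cut point is one reading.
    return [("/".join(rest[:i]), "/".join(rest[i:])) for i in range(1, len(rest) + 1)]


# Hypothetical link to the folder lint-plugin on the branch release/v2.
link = "https://github.com/example-org/example-repo/tree/release/v2/lint-plugin"
for branch, path in possible_splits(link):
    print(branch, "|", path)
```

Only one of the three readings matches the intended branch. Entering `example-org/example-repo@release/v2` in **Repository** and `lint-plugin` in **Plugin path** leaves nothing to guess.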

Then validate the plugin:

1. Select **Validate** to run the directory's validation checks on the plugin.
2. If a finding blocks submission, fix it in the repository and push the fix.
3. Validate again.

The [plugin pre-submission checklist](/docs/plugins/pre-submission-checklist) explains what each kind of finding means.

A validation result applies to one commit. If you push to the branch after validating, validate again before you continue.
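
One way to tell whether the branch has moved is to note the commit you validated and compare it with the branch head on GitHub. This minimal sketch uses `git ls-remote`; the helper names are hypothetical, and it assumes you recorded the full commit hash when you validated.

```python
import subprocess


def parse_branch_head(output, branch):
    """Hypothetical helper: find a branch's commit in `git ls-remote` output."""
    wanted = f"refs/heads/{branch}"
    for line in output.splitlines():
        # Each line has the form "<commit hash><TAB><ref name>".
        sha, ref = line.split("\t")
        if ref == wanted:
            return sha
    raise LookupError(f"branch not found: {branch}")


def needs_revalidation(remote, branch, validated_sha):
    """Hypothetical helper: True if the branch head differs from the validated commit."""
    result = subprocess.run(
        ["git", "ls-remote", remote, f"refs/heads/{branch}"],
        capture_output=True, text=True, check=True,
    )
    # Assumption: validated_sha is the full hash, not an abbreviated one.
    return parse_branch_head(result.stdout, branch) != validated_sha
```

Run from your clone, `needs_revalidation("origin", "main", validated_sha)` returns `True` when someone has pushed since you validated.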

**3. Check the listing details**

The **Listing details** step shows how the plugin appears in the directory, read from `plugin.json` and the README. To change a field before you submit, edit `plugin.json` or the README in the repository and validate again. Once the plugin is listed, its name and short description follow the version that's live, so to change them later, edit `plugin.json` or the README and publish a new version.

**4. Answer the data handling questions**

On the **Data handling** step, answer each question: whether the plugin reads or stores personal data, whether it sends data to services other than its declared connectors, how long it keeps data, and whether it's intended for people under 18.

**5. Complete the compliance step**

On the **Compliance** step:

1. Check that the contact email is an address where Anthropic can reach you about the submission.
2. Select all four acknowledgements.

**6. Review and submit**

On the **Review and submit** step:

1. Confirm the details.
2. Under **How new versions reach the directory**, choose **GitHub push webhook**, which is selected by default, or **Scheduled check only**. With either option, the directory also checks the tracked branch or tag for new commits on a schedule.
3. Select **Submit for review**.

If you kept **GitHub push webhook**, the **Plugin submitted for review** page offers **Set up push updates**. You need admin access to the repository on GitHub to set up the webhook.

To set up the webhook later, open the plugin from **Submissions** in the developer portal and select **Set up** under **Updates** on the **Settings** tab.

### Submission limits and duplicates

An organization can create up to 10 submissions in any 24-hour period, and saved drafts and withdrawn submissions count toward the limit. When your organization reaches the limit, the portal shows **Daily submission limit reached**.
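
If you have many plugins to submit, you can estimate when the next slot opens. This sketch reads "any 24-hour period" as a rolling window, which is an assumption about how the portal counts; `next_slot` and the timestamps are hypothetical.

```python
from datetime import datetime, timedelta, timezone

LIMIT = 10
WINDOW = timedelta(hours=24)  # Assumption: a rolling window, not a calendar day.


def next_slot(created_at, now):
    """Hypothetical helper: earliest time another submission could be created.

    created_at must include saved drafts and withdrawn submissions.
    """
    recent = sorted(t for t in created_at if now - t < WINDOW)
    if len(recent) < LIMIT:
        return now
    # Once the tenth-newest entry ages out, only nine remain in the window.
    return recent[-LIMIT] + WINDOW


# Hypothetical history: one submission per hour from 09:00 to 18:00 UTC.
start = datetime(2025, 1, 6, 9, tzinfo=timezone.utc)
history = [start + timedelta(hours=h) for h in range(10)]
print(next_slot(history, start + timedelta(hours=11)).isoformat())
# 2025-01-07T09:00:00+00:00
```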

Your organization can have one submission for each repository and folder. To continue an existing submission, open it from **Submissions** in the developer portal instead of creating a second one.

If another organization has already submitted the same repository and folder, the portal refuses **Submit for review** with **Already submitted by another organization**. If your organization owns the repository, email `directory@anthropic.com`. If the earlier submission is one you made through the Claude Console form, see [Move an earlier submission to the developer portal](/docs/directory/publish#move-an-earlier-submission-to-the-developer-portal).

### Connect your GitHub account

The portal checks your GitHub access before it lets you create a submission, submit it, publish the plugin, [relist](#withdraw-or-delist-a-plugin) it, or turn on [auto-publish](#publish-a-passing-version). It uses the GitHub account you connected to claude.ai in the organization you're submitting from, and asks GitHub whether that account can push to the repository. A GitHub connection you made in another Claude organization doesn't carry over. If the portal can't confirm push access, the action stops and you see one of these messages:

* **GitHub isn’t connected for this Claude organization**: select **Connect GitHub** in the message to connect your account, then try again
* **The connected GitHub account can’t push to this repository**: ask an admin of the repository to give your GitHub account write access, then try again

Validating a public repository doesn't run this check, so **Validate** can pass before you've connected GitHub. The check runs when you create the submission or submit it.
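
To confirm push access before you start, you can ask GitHub yourself. This minimal sketch reads the `permissions` object that the GitHub REST API returns for an authenticated repository request. It isn't the portal's own check: the helper names are hypothetical, and it assumes the token belongs to the same GitHub account you connected to claude.ai.

```python
import json
import urllib.request


def fetch_repository(owner, repo, token):
    """Hypothetical helper: fetch repository metadata as the token's account."""
    request = urllib.request.Request(
        f"https://api.github.com/repos/{owner}/{repo}",
        headers={
            "Accept": "application/vnd.github+json",
            # Assumption: the token belongs to the account connected to claude.ai.
            "Authorization": f"Bearer {token}",
        },
    )
    with urllib.request.urlopen(request) as response:
        return json.load(response)


def can_push(repository):
    """Hypothetical helper: read permissions.push, treating a missing value as no access."""
    return bool(repository.get("permissions", {}).get("push"))
```

If `can_push(fetch_repository(owner, repo, token))` returns `False`, ask a repository admin for write access before you submit.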

## Submit from a private repository

You can validate and submit a plugin while its repository is private, so review can start before you publish your code. The directory scans the plugin while the repository is still private, but publishing and relisting need the repository to be public.

The portal reads a private repository only when these conditions hold:

* **Your connected GitHub account can push to the repository.** This is the same check as [Connect your GitHub account](#connect-your-github-account)
* **You agree to the source upload.** The portal shows **This repository is private.** and asks you to confirm that the repository's source is uploaded to Anthropic for automated scanning and is visible to Anthropic reviewers
* **The Claude GitHub App is installed on the repository** and connected to your Claude organization. If it isn't, the portal shows **The Claude GitHub App can’t reach this repository** with an **Install the Claude GitHub App** link. Install it, then validate again

If you haven't agreed to the source upload yet and your GitHub account isn't connected, can't see the repository, or can't push to it, **Validate** shows only **Couldn’t find that repository, branch, tag, or commit**. The portal doesn't confirm that a private repository exists to someone who can't see it.

When you're ready to publish, make the repository public on GitHub, then select **Check for new commits** on the plugin's page. Until then, the page shows **Publishing needs a public repository**.
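
The conditions for each action can be sketched as a checklist. This is a simplified model of the rules on this page, not the portal's logic; `RepoState`, `missing_steps`, and the action names are hypothetical.

```python
from dataclasses import dataclass


@dataclass
class RepoState:
    """Hypothetical summary of a repository's setup."""
    is_private: bool
    can_push: bool
    agreed_to_upload: bool
    app_installed: bool


def missing_steps(state, action):
    """Hypothetical helper. action is "validate", "submit", "publish", or "relist"."""
    steps = []
    # Only validating a public repository skips the push check.
    if (state.is_private or action != "validate") and not state.can_push:
        steps.append("connect a GitHub account that can push")
    if state.is_private and action in ("publish", "relist"):
        steps.append("make the repository public")
    elif state.is_private:
        # Reading a private repository also needs consent and the GitHub App.
        if not state.agreed_to_upload:
            steps.append("agree to the source upload")
        if not state.app_installed:
            steps.append("install the Claude GitHub App")
    return steps


ready = RepoState(is_private=True, can_push=True, agreed_to_upload=True, app_installed=True)
print(missing_steps(ready, "submit"))   # []
print(missing_steps(ready, "publish"))  # ['make the repository public']
```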

## After you submit a plugin

When you select **Submit for review**, the directory scans the newest commit on the tracked branch or tag. Each scan validates the plugin against the directory's rules again and runs a security scan. [Prepare for the security scan](/docs/plugins/pre-submission-checklist#prepare-for-the-security-scan) describes what the security scan looks for.

To follow the submission, open the plugin from **Submissions** in the [developer portal](https://claude.ai/directory/manage). The **Versions** tab on the plugin's page lists each scanned commit with the result of its checks. When the newest version isn't live, the plugin's page says why. [Track your directory submission](/docs/directory/submission-status#plugin-bundle-statuses) explains what each status in the portal means and who acts next.

A finished scan leaves the version in one of these states:

* **Passes every check:** the version can be published, as described in [Publish a passing version](#publish-a-passing-version)
* **Held for a reviewer:** an Anthropic reviewer reads the version, and it can go live only after the reviewer clears it. The [plugin pre-submission checklist](/docs/plugins/pre-submission-checklist) lists the findings that hold a version
* **Doesn't pass:** the portal lists the rules that the version breaks. For a failed security scan, the portal shows the category of the finding when the scan recorded one, such as **Sends data to an undisclosed destination**

If the directory can't fetch a commit, or a scan ends without a result, the plugin's page says whether the directory retries on its own or whether something in the repository needs fixing. After any fix, select **Check for new commits** on the plugin's page to run the scan again.

### Fix a failed version

To fix a version that doesn't pass, first check whether the submission was rejected. A submission is rejected when a reviewer rejects it, or when the security scan fails on a plugin that has never been published. A rejected submission says that the version was not approved, and only a rejected submission shows **Resubmit for review** on its **Review** tab.

* **If the submission was rejected:** the directory stops scanning it. To resubmit:
  1. Read any changes that the reviewer asked for under **Requested changes** on the **Review** tab.
  2. Update the plugin and push the fix.
  3. Select **Resubmit for review** on the **Review** tab. Resubmitting runs every check again.
* **If the submission wasn't rejected:** push a fix to the tracked branch, then select **Check for new commits** on the plugin's page. Without that step, the directory finds the new commit at its next scheduled check
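
The choice between the two paths can be sketched as a small rule. The function and parameter names are hypothetical, and the sketch covers only the two causes of rejection described here.

```python
def control_after_fix(reviewer_rejected, security_scan_failed, ever_published):
    """Hypothetical helper: name the control to select after you push a fix."""
    # A failed security scan rejects only a plugin that was never published.
    rejected = reviewer_rejected or (security_scan_failed and not ever_published)
    if rejected:
        # The directory stops scanning a rejected submission until you resubmit.
        return "Resubmit for review"
    return "Check for new commits"


print(control_after_fix(False, True, False))  # Resubmit for review
print(control_after_fix(False, True, True))   # Check for new commits
```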

### Appeal a refusal or a rejection

A refusal stops one version, and a rejection stops the submission until you resubmit it. If you think the directory got either decision wrong, open the plugin from **Submissions** in the [developer portal](https://claude.ai/directory/manage) and select **Appeal this decision**. Say why the decision should change, write your statement, and select **Send appeal**. Replies show on the appeal's case page.

A member who can edit the plugin can appeal each decision once, and the plugin's page shows the deadline when there is one. If the page doesn't offer an appeal, [contact Anthropic](/docs/directory/submission-status#contact-anthropic-about-a-submission).

The appeal rules depend on which decision you're appealing:

* **A refused version:** if Anthropic agrees, that version is published. A new commit replaces the version, and the appeal no longer applies
* **A rejected submission:** appeal before you edit or resubmit the plugin. After either, the rejection can't be appealed

### Publish a passing version

A version that passes every check isn't live until it's published. When the first version passes, select **Publish** on the plugin's page.

The **Auto-publish** row on the plugin's **Overview** tab says which publish setting Anthropic has applied to your plugin. The settings include:

* **The reviewer publishes only the first version**: you select **Publish** for the first version and a reviewer publishes it. Later versions that pass go live by themselves unless you turn auto-publish off or the plugin is waiting for a reviewer
* **You publish the first version**: you select **Publish** for the first version and it goes live. Later versions that pass go live by themselves unless you turn auto-publish off or the plugin is waiting for a reviewer

You set auto-publish with the **Auto-publish passing versions** toggle on the **Review and submit** step. After you submit, change it with the **Publish new versions automatically** toggle on the plugin's **Settings** tab. Anthropic can change a plugin's publish setting, so turn auto-publish off if you don't want later versions to go live by themselves.
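
The two settings differ only for the first version, which this sketch makes explicit. It models only the settings listed here, and the setting keys, function name, and return strings are hypothetical.

```python
def passing_version_outcome(setting, first_version, auto_publish, waiting_for_reviewer):
    """Hypothetical helper: describe what happens to a version that passes every check.

    setting is "reviewer_first" or "you_first" (hypothetical keys).
    """
    if first_version:
        # Under both settings, the first version starts with you selecting Publish.
        if setting == "reviewer_first":
            return "select Publish, then a reviewer publishes it"
        return "select Publish and it goes live"
    # Later versions follow the same rule under both settings.
    if auto_publish and not waiting_for_reviewer:
        return "goes live by itself"
    return "doesn't go live by itself"


print(passing_version_outcome("you_first", False, True, False))   # goes live by itself
print(passing_version_outcome("you_first", False, False, False))  # doesn't go live by itself
```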

If a submission is stuck, see [Contact Anthropic about a submission](/docs/directory/submission-status#contact-anthropic-about-a-submission) for the channel to use for a plugin.

## Update a published plugin

After the first submission, you keep the listing current by releasing the way you already do. When you merge to the tracked branch, the directory picks up the commit and checks it. If the submission follows a tag, release a new version by changing the tracked tag, as described in [Change the tracked branch or tag](#change-the-tracked-branch-or-tag).

The directory checks the tracked branch or tag for new commits on a schedule. If you set up the GitHub push webhook, the directory also checks when you push, without waiting for the schedule.

* **To set up the webhook after you submit:** select **Set up** under **Updates** on the plugin's **Settings** tab
* **To check right away:** open the plugin from **Submissions** in the [developer portal](https://claude.ai/directory/manage) and select **Check for new commits**

The repository doesn't have to be dedicated to the plugin. If the plugin is one folder in a larger repository, give that folder as the plugin path when you submit; the directory reads and scans only that folder.

A new version that passes is published according to the plugin's [publish setting](#publish-a-passing-version). The listing keeps serving the last published version until a new version is published, including when a new version doesn't pass or is held for a reviewer. If the security scan fails a new version, later versions also wait until an Anthropic reviewer clears the plugin.
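
To see which version stays live across several scans, here is a minimal sketch. It assumes auto-publish is on and no reviewer acts during the sequence; the function, result labels, and version names are hypothetical.

```python
def live_version(published, scans):
    """Hypothetical helper: return the version served after a sequence of scans.

    Each scan is (version, result), where result is "passed",
    "failed", or "security_failed" (hypothetical labels).
    """
    waiting_for_reviewer = False
    for version, result in scans:
        if result == "security_failed":
            # Later versions wait too; this sketch assumes no reviewer clears the plugin.
            waiting_for_reviewer = True
        elif result == "passed" and not waiting_for_reviewer:
            # Assumption: auto-publish is on, so a passing version goes live.
            published = version
        # "failed" leaves the last published version in place.
    return published


print(live_version("v1", [("v2", "failed"), ("v3", "passed")]))           # v3
print(live_version("v1", [("v2", "security_failed"), ("v3", "passed")]))  # v1
```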

If your `plugin.json` sets `version`, raise it with every release.
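
A release script can raise the version for you. This minimal sketch assumes the version has the form `MAJOR.MINOR.PATCH` with no suffix and that the file uses two-space indentation; the helper names are hypothetical.

```python
import json
from pathlib import Path


def bump_patch(version):
    """Hypothetical helper. Assumption: version looks like "1.4.2"."""
    major, minor, patch = (int(part) for part in version.split("."))
    return f"{major}.{minor}.{patch + 1}"


def bump_manifest(plugin_dir):
    """Hypothetical helper: raise the patch version in plugin.json, if one is set."""
    manifest = Path(plugin_dir) / ".claude-plugin" / "plugin.json"
    data = json.loads(manifest.read_text(encoding="utf-8"))
    if "version" not in data:
        return None  # The manifest sets no version, so leave the file unchanged.
    data["version"] = bump_patch(data["version"])
    # Assumption: two-space indentation matches the existing file.
    text = json.dumps(data, indent=2, ensure_ascii=False) + "\n"
    manifest.write_text(text, encoding="utf-8")
    return data["version"]
```

Commit the changed `plugin.json` with the release so the scanned commit carries the new version.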

### Change the tracked branch or tag

The tracked branch or tag is where the directory checks for new versions of your plugin. To follow a different one, edit the **Tracked branch or tag** field on the plugin's **Settings** tab and select **Save**. The directory then scans the newest commit there as a new version.
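
If you release with tags, one way to script creating and pushing the new tag is sketched here; the helper names and the tag `v1.2.0` are hypothetical, and it assumes your GitHub remote is named `origin`.

```python
import subprocess


def tag_release_commands(tag, remote="origin"):
    """Hypothetical helper. Assumption: the GitHub remote is named origin."""
    return [
        # Create an annotated tag on the commit that is currently checked out.
        ["git", "tag", "-a", tag, "-m", f"Release {tag}"],
        # Push only that tag, using its full ref name.
        ["git", "push", remote, f"refs/tags/{tag}"],
    ]


def tag_release(repo_dir, tag):
    """Hypothetical helper: create and push the tag, stopping at the first failure."""
    for command in tag_release_commands(tag):
        subprocess.run(command, cwd=repo_dir, check=True)
```

After `tag_release(".", "v1.2.0")` succeeds, enter `v1.2.0` in **Tracked branch or tag** and select **Save**.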

A version that is already live stays up when you change the tracked branch or tag, and the directory cancels a publish request that is still waiting. You can't change the branch or tag while the plugin is with a reviewer.

You can't change a submission's repository and folder after you submit. To list a plugin from a different repository or folder, create a new submission.

## Withdraw or delist a plugin

You can take a submission back at any stage from its page in the developer portal. Open the plugin from **Submissions** at [claude.ai/directory/manage](https://claude.ai/directory/manage). The control you see depends on how far the submission got:

* **A draft you haven't submitted**: select **Delete draft**. The draft leaves your list.
* **A submission that's in review and was never published**: select **Withdraw submission**, in the page header or on the **Settings** tab. The submission leaves your list and drops out of scanning and review, and nothing is published. To try again later, submit the same repository and path, which reopens it. A withdrawn submission still counts toward the [10 submissions per 24 hours](#submission-limits-and-duplicates) limit.
* **A plugin that's live in the directory**: open the menu in the page header and select **Delist plugin**. This asks the directory to stop listing it, which can take time to reach every Claude app. People who already installed the plugin stop getting updates, and their copy may be removed. While the request is pending, the menu shows **Delist requested**.

To bring a delisted plugin back, select **Relist plugin** on its page. Relisting is a request, not an instant switch: the directory may apply it directly or send it to a reviewer, and it can be declined. To change what's listed rather than remove it, [update the published plugin](#update-a-published-plugin) instead.

## Next steps

* [Track your submission](/docs/directory/submission-status#plugin-bundle-statuses): check what the status next to your plugin's name means and who acts next
* [Plugin pre-submission checklist](/docs/plugins/pre-submission-checklist): fix each validation and scan finding
* [After publishing](/docs/connectors/building/after-publishing): update your plugin and listing, and delist
* [Track published plugin usage](/docs/connectors/building/after-publishing#track-published-plugin-usage): see installs, versions, runs, and error rates on the plugin's **Usage** tab
* [Manage your directory listing](/docs/connectors/building/managing-your-listing): for an MCP connector, check health and usage metrics and edit the listing